Claude both gives and receives reviews. It reviews incoming PRs against the organization's policies and addresses review comments on its own PRs. This frees engineers to focus their own review on behavior, which comes down to judging intent and risk.
What changes
| Traditional | AI-native |
|---|---|
| Review capacity is planned around human output. A PR waits for a reviewer to read all of it, review quality varies with the reviewer's load, and the author chases while the backlog grows. | All PRs get an identical set of review passes, with findings ranked by severity. Human attention moves up a level, to whether the change does what the plan intended and whether the risk is acceptable. |
Getting started
- Prerequisites: An updated `CLAUDE.md` file from Stage 3: Build; skills, if the review passes are to enforce written policies; and defined subagents.
- Infrastructure: A repo with the Claude integration installed, either the managed Code Review service enabled by an Owner of your Claude organization or the claude-code-action running in your own CI, with model calls through Amazon Bedrock, Google Cloud's Vertex AI, or Microsoft Foundry where needed (the CI/CD play covers the deployment options). You also need branch protection that requires a code owner's approval, as Governance considerations explains.
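The file-based prerequisites can be checked with a small preflight script. This is a minimal sketch: the function name is hypothetical, and it assumes subagents live in `.claude/agents/`, skills in `.claude/skills/<name>/SKILL.md`, and `CODEOWNERS` in one of the locations GitHub searches. Adjust the paths to your layout.

```python
from pathlib import Path

# Locations GitHub searches for a CODEOWNERS file.
CODEOWNERS_LOCATIONS = (".github/CODEOWNERS", "CODEOWNERS", "docs/CODEOWNERS")


def missing_prerequisites(repo: Path, enforce_policies: bool = True) -> list[str]:
    """Hypothetical helper: name each prerequisite the checkout lacks."""
    missing = []
    if not (repo / "CLAUDE.md").is_file():
        missing.append("CLAUDE.md")
    # Assumption: one markdown file per subagent.
    if not any((repo / ".claude" / "agents").glob("*.md")):
        missing.append("subagents")
    # Skills matter only when the passes enforce written policies.
    # Assumption: one directory per skill, each holding a SKILL.md.
    if enforce_policies and not any((repo / ".claude" / "skills").glob("*/SKILL.md")):
        missing.append("skills")
    if not any((repo / path).is_file() for path in CODEOWNERS_LOCATIONS):
        missing.append("CODEOWNERS")
    return missing


if __name__ == "__main__":
    print(missing_prerequisites(Path(".")))
```

The script sees only files in the checkout. It does not check the integration itself or branch protection, so verify them separately.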
How to execute it
- The managed Code Review service is the fastest start. An Owner of your Claude organization enables it and selects repositories. Run the review in your own CI with the claude-code-action when you need control of the pipeline or want API calls routed through your own cloud agreement (the CI/CD play covers that plumbing).
- The tech lead writes the review policy as `REVIEW.md` at the repo root, divided into the passes the organization cares about: bugs and logical errors; security and vulnerabilities; compliance against the spec (`spec.md` from the requirements play), the implementation plan (`plan.md` from the plan mode play), and design principles. `REVIEW.md` also defines what counts as Important as opposed to a Nit, and what to skip.
- The tech lead sets the human threshold. Findings do not approve or block a PR on their own, and branch protection still requires approval from a code owner. A platform engineer who wants to gate merges on findings can read the severity counts that the check run publishes as a machine-readable tally.
- When a reviewer or the author tags `@claude` on a review comment, Claude addresses the comment and pushes the fix. The PR thread records both the request and the change. This fix loop runs through the claude-code-action. In the managed service, commenting `@claude review` requests a fresh review instead. For PRs Claude opened, go further and let Claude babysit the PR to merge. Teams wrap the loop in a custom slash command that sweeps the unresolved review comments and failing checks on the PR, addresses them, and pushes the fixes, until the PR is green and waiting only on code owner approval.
- Review findings feed back into `CLAUDE.md`. When a review flags a mistake for the second time, the correction goes into `CLAUDE.md` as part of that review, and because review reads `CLAUDE.md`, the mistake is caught from the next PR onwards. Review also flags when a change has made `CLAUDE.md` outdated.
- Once a month the tech lead tunes the setup by rating findings so the reviewer improves and by capping Nit volume in `REVIEW.md`. Generated paths and anything CI already enforces are excluded.
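A merge gate built on the severity tally needs only a few lines. This is a minimal sketch, assuming the tally has already been extracted from the check run as a JSON object. The tally has `nit`, `normal` and `pre_existing` keys, and `normal` holds the count of Important findings. The function name is hypothetical.

```python
import json


def gate_exit_code(tally_json: str, max_important: int = 0) -> int:
    """Hypothetical gate: return 1 to fail the CI step, 0 to pass it."""
    try:
        # The tally looks like {"nit": 1, "normal": 2, "pre_existing": 0};
        # the "normal" key counts Important findings.
        important = int(json.loads(tally_json)["normal"])
    except (ValueError, KeyError, TypeError):
        # Fail closed: an unreadable tally must not pass as a clean review.
        return 1
    # Nits never block; only Important findings count against the limit.
    return 1 if important > max_important else 0


print(gate_exit_code('{"nit": 1, "normal": 2, "pre_existing": 0}'))  # prints 1
print(gate_exit_code('{"nit": 4, "normal": 0, "pre_existing": 0}'))  # prints 0
```

In CI, pass the result to `sys.exit` and mark the step as a required check. The gate can only block a merge; approval still comes from a code owner.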
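The babysitting loop can be sketched as control flow. The slash command itself gives Claude instructions rather than running code like this, so treat the block as a model of its behavior. The `PullRequest` interface, its methods, and the `max_rounds` limit are all hypothetical.

```python
from typing import Protocol


class PullRequest(Protocol):
    """Hypothetical view of a PR; not a real library interface."""

    def wait_for_checks(self) -> None: ...
    def unresolved_comments(self) -> list[str]: ...
    def failing_checks(self) -> list[str]: ...
    def fix_and_push(self, items: list[str]) -> None: ...


def babysit(pr: PullRequest, max_rounds: int = 5) -> bool:
    """Return True once only code owner approval is outstanding."""
    for _ in range(max_rounds):
        # Let CI settle so the sweep sees results for the latest push.
        pr.wait_for_checks()
        work = pr.unresolved_comments() + pr.failing_checks()
        if not work:
            return True
        pr.fix_and_push(work)
    # Assumed safeguard: stop pushing after max_rounds, and report
    # whether the final push left anything open for a person to handle.
    pr.wait_for_checks()
    return not (pr.unresolved_comments() or pr.failing_checks())
```

The interface deliberately has no approve or merge method, so the loop ends at a green PR and leaves the decision to the code owner.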
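The rule that a mistake flagged twice goes into `CLAUDE.md` can be written as a simple count. This is a minimal sketch, assuming each finding has been given a stable label so repeats can be recognized. The labels, correction text, and function name are hypothetical.

```python
from collections import Counter


def corrections_to_add(
    flagged: list[str], corrections: dict[str, str], claude_md: str
) -> list[str]:
    """Hypothetical helper: corrections that are due but not yet recorded."""
    counts = Counter(flagged)  # label -> number of times review flagged it
    return [
        corrections[label]
        for label, seen in counts.items()
        # Second occurrence or later, a correction exists, and it is new.
        if seen >= 2 and label in corrections and corrections[label] not in claude_md
    ]


# Illustrative labels and corrections only.
history = ["logs-pii", "missing-cache", "logs-pii"]
rules = {
    "logs-pii": "Never log a whole upstream response.",
    "missing-cache": "Cache calls to rate-limited services.",
}
print(corrections_to_add(history, rules, claude_md=""))
# prints ['Never log a whole upstream response.']
```

Waiting for the second occurrence keeps one-off slips out of `CLAUDE.md`, so the file collects patterns rather than a log of every finding.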
What it looks like
`REVIEW.md`:

    # Review instructions

    ## Passes
    Run three passes and tag each finding with its pass:
    - Bugs: logic errors, broken edge cases, subtle regressions
    - Security: injection risks, authentication gaps, PII in logs
    - Compliance: the change matches spec.md, plan.md and our design principles

    ## What Important means here
    Reserve Important for findings that would break behavior, leak data
    or breach a policy. Style and naming are nits.

    ## Cap the nits
    Report at most five nits per review; summarize the rest as a count.

    ## Do not report
    Generated files under src/gen/ and anything CI already enforces.

This example shows what the check run lists for a pull request that adds a claim status panel to an insurer's customer portal, where claims-core is the older internal system behind the portal's backend:

| Severity | File:Line | Issue |
|---|---|---|
| Important | portal/src/claims/StatusPanel.tsx:22 | Compliance: the panel fetches on every render. plan.md says it must cache, because claims-core allows 50 requests a second |
| Important | claims-api/routes/status.py:31 | Security: the error path logs the whole claims-core response, which includes policy_holder_name |
| Nit | claims-api/tests/test_status.py:8 | Bugs: no test covers a paid claim with no expected date |
The first finding exists only because the compliance pass reads the committed `plan.md`, which a reviewer looking at the diff alone would not have open.
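Claude follows `REVIEW.md` as written instructions, but the effect of its nit cap and generated-path rule is easy to state precisely. This is a minimal sketch of that effect, not how the service is implemented; the `Finding` type and `apply_policy` function are hypothetical.

```python
from dataclasses import dataclass


@dataclass(frozen=True)
class Finding:
    """Hypothetical record mirroring one row of the check run table."""

    severity: str  # "Important" or "Nit"
    location: str  # File:Line
    issue: str


def apply_policy(
    findings: list[Finding],
    nit_cap: int = 5,
    skip: tuple[str, ...] = ("src/gen/",),
) -> tuple[list[Finding], int]:
    """Return the findings to report and the count of summarized nits."""
    # Drop findings in generated files.
    kept = [f for f in findings if not f.location.startswith(skip)]
    important = [f for f in kept if f.severity == "Important"]
    nits = [f for f in kept if f.severity == "Nit"]
    # Important findings are never capped and are listed first.
    return important + nits[:nit_cap], max(len(nits) - nit_cap, 0)
```

For the pull request in the table, all three rows survive and no nits are summarized: none of the paths is under `src/gen/`, and one nit is below the cap of five.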
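One way the security finding in `status.py` could be fixed is to log an allowlist of fields instead of the whole claims-core response. This is a sketch under stated assumptions: only `policy_holder_name` comes from the finding, while the other field names, the logger name, and the functions are hypothetical.

```python
import logging

logger = logging.getLogger("claims_api.status")  # hypothetical logger name

# Assumption: these two fields exist and contain no PII.
LOGGABLE_FIELDS = ("claim_id", "status")


def loggable(response: dict) -> dict:
    """Keep only the fields known to be safe to log."""
    return {key: response[key] for key in LOGGABLE_FIELDS if key in response}


def log_upstream_error(response: dict) -> None:
    """Log a claims-core failure without policy_holder_name or other PII."""
    logger.error("claims-core error: %s", loggable(response))
```

An allowlist is safer here than deleting `policy_holder_name` by name, because any personal field claims-core adds later stays out of the logs by default.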
Governance considerations
Separation of duties holds only if branch protection requires a person's approval. A plain count of required approvals isn't enough, because GitHub can count a bot's approving review toward it. So require review from code owners, give every path an owner, and make sure those owners are people. Also dismiss approvals when new commits are pushed, turn off bypass, and keep code owners' credentials away from agents. With those in place, approval comes from a human, informed by the findings. The review policy in `REVIEW.md` is applied to all PRs, and findings, fixes, ratings, and approvals are logged in the PR history, so the PR is the audit record.
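Most of these settings can be audited mechanically. This is a minimal sketch, assuming `protection` holds the JSON from GitHub's REST endpoint for getting branch protection (check the field names against the current API, and note that repos using rulesets expose different data). The function name and the `agent_accounts` set are hypothetical.

```python
def protection_gaps(
    protection: dict, codeowners: str, agent_accounts: set[str]
) -> list[str]:
    """Hypothetical audit: list the ways a PR could merge without a human owner."""
    gaps = []
    # Assumption: field names follow GitHub's branch protection response.
    reviews = protection.get("required_pull_request_reviews", {})
    if not reviews.get("require_code_owner_reviews"):
        gaps.append("code owner review not required")
    if not reviews.get("dismiss_stale_reviews"):
        gaps.append("approvals survive new commits")
    bypass = reviews.get("bypass_pull_request_allowances", {})
    admins_bound = protection.get("enforce_admins", {}).get("enabled")
    if not admins_bound or any(bypass.get(k) for k in ("users", "teams", "apps")):
        gaps.append("bypass is possible")

    # Each CODEOWNERS rule is a pattern followed by its owners.
    lines = (line.split("#", 1)[0].split() for line in codeowners.splitlines())
    rules = [parts for parts in lines if parts]
    if not any(rule[0] == "*" and len(rule) > 1 for rule in rules):
        gaps.append("no catch-all owner")
    for pattern, *owners in rules:
        if not owners:
            # The last matching rule wins, so an empty rule removes ownership.
            gaps.append(f"{pattern} has no owner")
        elif agent_accounts.intersection(owners):
            gaps.append(f"{pattern} is owned by an agent account")
    return gaps
```

The sketch does not expand teams, so check separately that no agent account belongs to an owning team. Keeping owners' credentials away from agents is also outside what this data can show.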
How to measure it
- Leading indicator: Time to first review, which should fall to minutes, and the share of review comments resolved without a human touching the branch, both measured from data stored directly in Git.
- Lagging indicator: Defects and vulnerabilities caught before merge compared with those escaping to production, taken from the PR history and the incident tracker.
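These indicators reduce to three small calculations. This is a minimal sketch, assuming the PR records have already been exported and each has received a review. The record fields, the choice of median, and the catch-rate ratio are assumptions, and the sample values are placeholders rather than measurements.

```python
from dataclasses import dataclass
from datetime import datetime
from statistics import median


@dataclass(frozen=True)
class ReviewedPR:
    """Hypothetical export of one reviewed PR."""

    opened: datetime
    first_review: datetime
    comments_resolved: int
    resolved_without_human: int  # no human commit touched the branch


def median_minutes_to_first_review(prs: list[ReviewedPR]) -> float:
    # Median, so one PR left over a weekend does not skew the result.
    return median((p.first_review - p.opened).total_seconds() / 60 for p in prs)


def share_resolved_without_human(prs: list[ReviewedPR]) -> float:
    total = sum(p.comments_resolved for p in prs)
    return sum(p.resolved_without_human for p in prs) / total if total else 0.0


def catch_rate(caught_before_merge: int, escaped: int) -> float:
    # Fraction of all known defects that review stopped before merge.
    total = caught_before_merge + escaped
    return caught_before_merge / total if total else 0.0


# Placeholder records for illustration only.
prs = [
    ReviewedPR(datetime(2025, 1, 6, 9, 0), datetime(2025, 1, 6, 9, 4), 4, 3),
    ReviewedPR(datetime(2025, 1, 6, 10, 0), datetime(2025, 1, 6, 10, 10), 4, 1),
]
print(median_minutes_to_first_review(prs))  # prints 7.0
print(share_resolved_without_human(prs))  # prints 0.5
print(catch_rate(9, 1))  # prints 0.9
```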