The intent.md file, which kicks off the software development process, can originate through several routes: a person has an idea, a ticket is filed, or an alert surfaces an incident (see Stage 6: Maintain).

When a person has an idea, they brainstorm with Claude and produce a Markdown proto-spec. In the traditional software development lifecycle (SDLC), that person would instead have to convince a member of the product team to write the idea up with them or on their behalf.

The proto-spec Claude generates is saved as intent.md. It is human-readable, version-controlled, and immediately consumable by the next stage.

Regardless of whether the intent originates from an event trigger or a person, the same steps apply: the product owner reviews and corrects the agent-written intent.md before it is committed.

What changes

| Traditional | AI-native |
| --- | --- |
| An idea passes through backlog entries, user stories, story points, and refinement meetings before anyone can act on it. Ownership transfers at each handoff, so what reaches engineering is several steps removed from what the originator meant. | The originator brainstorms with Claude and writes the result down as intent.md, a proto-spec in the originator's own terms. The artifact contains what is wanted, why, and under which constraints. Repeat processes are encoded via skills. |

Getting started

  • Prerequisites: None.
  • Infrastructure: Claude access for people who are not engineers (claude.ai or Cowork); an agreed intent.md template; and a shared, version-controlled home for intent that the product owner watches. For a single product, the simplest home is an intent/ folder in the product repo, which keeps the artifact chain next to the code derived from it. A dedicated intent repo is only worth the overhead when intent spans many repositories; in a monorepo, the home is simply a directory. The Legacy systems section in Stage 3: Build covers how this home relates to Jira or another requirements tool that already holds the record.

Setting this up is a one-time task for the platform or engineering team. A technical team member stands up the intent home and decides who can write to it, since contributors will come from across the organization.
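
The one-time setup could be scripted along these lines. This is a minimal sketch, assuming a GitHub-hosted product repo: it creates the intent/ folder with a template and adds a CODEOWNERS rule so the product owner is asked to review changes there. The function name, the TEMPLATE.md file name, and the use of CODEOWNERS are assumptions made for illustration; the section headings follow the example intent.md in this guide.

```python
from pathlib import Path

# Section headings mirror the example intent.md; the placeholders are hypothetical.
TEMPLATE = """# Intent: <title>
Author: <name> (<team>). Status: draft.
## Problem
## Proposed outcome
## Affected users and systems
## Constraints
## Open questions
"""


def scaffold_intent_home(repo: Path, owner: str) -> list[Path]:
    """Hypothetical helper: create intent/TEMPLATE.md and a CODEOWNERS rule."""
    intent_dir = repo / "intent"
    intent_dir.mkdir(parents=True, exist_ok=True)

    # Never overwrite a template the team has already agreed on.
    template = intent_dir / "TEMPLATE.md"
    if not template.exists():
        template.write_text(TEMPLATE, encoding="utf-8")

    # GitHub uses the first CODEOWNERS it finds in this order, so reuse an
    # existing file rather than shadowing it with a new one.
    candidates = [
        repo / ".github" / "CODEOWNERS",
        repo / "CODEOWNERS",
        repo / "docs" / "CODEOWNERS",
    ]
    codeowners = next((p for p in candidates if p.exists()), candidates[0])
    codeowners.parent.mkdir(parents=True, exist_ok=True)

    lines = []
    if codeowners.exists():
        lines = codeowners.read_text(encoding="utf-8").splitlines()

    # Append the rule once; the last matching pattern takes precedence.
    rule = f"/intent/ {owner}"
    if rule not in lines:
        lines.append(rule)
        codeowners.write_text("\n".join(lines) + "\n", encoding="utf-8")

    return [template, codeowners]
```

Calling `scaffold_intent_home(Path("."), "@example-org/product-owners")` (a hypothetical team handle) twice leaves the repo in the same state as calling it once. CODEOWNERS only routes review requests: write access still comes from repository permissions, and making the review mandatory takes a branch protection rule or ruleset.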

Once the repository exists, contributors without Git experience don't need to use Git directly. Instead, a connector to the version-control system (e.g., GitHub) lets Claude commit Markdown files on their behalf from claude.ai or Cowork.
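
To see why no local Git client is needed, here is a sketch of how a single Markdown file can be committed over HTTP using GitHub's "create or update file contents" REST endpoint. It is not how any particular connector is implemented; the function name, its parameters, and the commit message format are assumptions. The sketch only builds the request and does not send it.

```python
import base64
import json
from urllib.parse import quote
from urllib.request import Request


def build_commit_request(
    owner: str,
    repo: str,
    path: str,
    markdown: str,
    branch: str,
    author_name: str,
    author_email: str,
    token: str,
) -> Request:
    """Hypothetical helper: build the PUT request that creates one new file."""
    body = {
        "message": f"Add {path}",  # assumed commit message convention
        # The endpoint expects the file content Base64-encoded.
        "content": base64.b64encode(markdown.encode("utf-8")).decode("ascii"),
        "branch": branch,  # the branch must already exist
        # Credit the originator as the commit author.
        "author": {"name": author_name, "email": author_email},
    }
    return Request(
        url=f"https://api.github.com/repos/{owner}/{repo}/contents/{quote(path)}",
        data=json.dumps(body).encode("utf-8"),
        method="PUT",
        headers={
            "Authorization": f"Bearer {token}",
            "Accept": "application/vnd.github+json",
            "Content-Type": "application/json",
        },
    )
```

Passing the result to `urllib.request.urlopen` would create the commit. Setting the author explicitly keeps the originator's name in the Git history even when a service account holds the token. Updating an existing file additionally requires the `sha` of the blob being replaced.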

How to execute it

  1. The originator describes the problem to Claude in their own words: what they cannot do today, who the idea affects, what better looks like, or what is out of scope. No formal language is required.
  2. Brainstorm until the idea is concrete. Claude asks the questions an analyst would ask: scope, users, constraints, and what success looks like.
  3. Ask Claude to write the result as intent.md using the organization's template, which can be encoded as a skill set up by a technical team member and signed off by a lead. The template can cover the problem, proposed outcome, affected users and systems, constraints, and open questions.
  4. The originator corrects anything Claude misunderstood.
  5. Commit intent.md to the shared home. Author and timestamp join the record, and the product owner picks the idea up from there.
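
The mechanical part of steps 3 and 5, turning the brainstorm's answers into a templated file with a predictable location, can be sketched as follows. In practice Claude writes the file by following the template; the code only makes the structure explicit. The `Intent` class, both helper functions, and the intent/<slug>/intent.md layout are assumptions for illustration.

```python
import re
from dataclasses import dataclass, field


@dataclass
class Intent:
    """Hypothetical container for the answers gathered during the brainstorm."""
    title: str
    author: str
    team: str
    problem: str
    outcome: str
    affected: str
    constraints: str
    open_questions: list[str] = field(default_factory=list)
    status: str = "draft"


def render_intent(intent: Intent) -> str:
    """Render the answers into the template's fixed section order."""
    sections = [
        ("Problem", intent.problem),
        ("Proposed outcome", intent.outcome),
        ("Affected users and systems", intent.affected),
        ("Constraints", intent.constraints),
        # State "None." explicitly so an empty list does not look forgotten.
        ("Open questions", "\n".join(intent.open_questions) or "None."),
    ]
    lines = [
        f"# Intent: {intent.title}",
        f"Author: {intent.author} ({intent.team}). Status: {intent.status}.",
    ]
    for heading, body in sections:
        lines += [f"## {heading}", body]
    return "\n".join(lines) + "\n"


def intent_path(title: str) -> str:
    """Assumed layout: one folder per change, named after the title."""
    slug = re.sub(r"[^a-z0-9]+", "-", title.lower()).strip("-")
    return f"intent/{slug}/intent.md"


print(intent_path("claims status self-service"))
# prints intent/claims-status-self-service/intent.md
```

A folder per change is one way to let later artifacts such as spec.md sit beside the intent they came from.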

What it looks like

intent.md:

```markdown
# Intent: claims status self-service
Author: J. Ortiz (claims operations). Status: draft.
## Problem
Customers phone the contact center to ask where their claim is.
Handlers spend roughly a third of call time on status-only queries.
## Proposed outcome
Customers see claim status, next step and expected date in the portal.
## Affected users and systems
Claims handlers, portal team, claims-core API.
## Constraints
No new PII in the portal session. Existing authentication only.
## Open questions
Do third-party loss adjusters need access too?
```
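
Because the template has fixed headings, a draft like this one can be checked for completeness before the product owner reads it. A minimal sketch, assuming the five headings in the example are the agreed template; the function name, the messages, and the rule that Open questions may be empty are assumptions.

```python
import re

# Headings taken from the example intent.md.
REQUIRED = [
    "Problem",
    "Proposed outcome",
    "Affected users and systems",
    "Constraints",
    "Open questions",
]
MAY_BE_EMPTY = {"Open questions"}  # assumption: a draft can have none left


def check_intent(text: str) -> list[str]:
    """Hypothetical lint: return a list of findings, empty if the draft passes."""
    findings = []
    if not re.search(r"^# Intent: \S", text, re.MULTILINE):
        findings.append("missing title")
    if not re.search(r"^Author: \S", text, re.MULTILINE):
        findings.append("missing author")

    # Group the non-blank lines under the "## " heading that precedes them.
    sections: dict[str, list[str]] = {}
    current = None
    for line in text.splitlines():
        if line.startswith("## "):
            current = line[3:].strip()
            sections.setdefault(current, [])
        elif current is not None and line.strip():
            sections[current].append(line.strip())

    for name in REQUIRED:
        if name not in sections:
            findings.append(f"missing section: {name}")
        elif not sections[name] and name not in MAY_BE_EMPTY:
            findings.append(f"empty section: {name}")
    return findings
```

A check like this only confirms structure. Whether the problem is real and the outcome worth pursuing remains the product owner's call.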

Governance considerations

The evidence is the committed intent.md, whose author, timestamp, and full revision history are logged in the Git history of the intent home. The product owner is the approver: accepting the intent into Stage 2: Design is recorded as the merge, and rejecting it is recorded as the closed review.
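
One way to pull that evidence for an audit is to read the file's log directly. This sketch assumes the `git` command is on the PATH and a clone of the intent home is available; the `Revision` class and function names are hypothetical.

```python
import subprocess
from dataclasses import dataclass
from datetime import datetime, timezone

# Commit hash, author name, author date (Unix time), and subject, tab-separated.
LOG_FORMAT = "%H%x09%an%x09%at%x09%s"


@dataclass(frozen=True)
class Revision:
    """Hypothetical record of one change to an intent.md."""
    commit: str
    author: str
    authored_at: datetime
    subject: str


def parse_log(output: str) -> list[Revision]:
    """Parse LOG_FORMAT output and return the revisions oldest first."""
    revisions = []
    for line in output.splitlines():
        if not line:
            continue
        # Split at most three times so tabs inside the subject are preserved.
        commit, author, seconds, subject = line.split("\t", 3)
        when = datetime.fromtimestamp(int(seconds), tz=timezone.utc)
        revisions.append(Revision(commit, author, when, subject))
    revisions.reverse()  # git log lists the newest commit first
    return revisions


def intent_history(repo: str, path: str) -> list[Revision]:
    """Read the history of one file, following it across renames."""
    result = subprocess.run(
        ["git", "-C", repo, "log", "--follow", f"--format={LOG_FORMAT}", "--", path],
        check=True,
        capture_output=True,
        text=True,
    )
    return parse_log(result.stdout)
```

The first entry returned gives the original author and timestamp. Two repository settings affect how complete this record is: squash merges collapse a branch's revisions into one commit, and force pushes can rewrite history unless the branch is protected. A closed, unmerged review lives in the hosting platform rather than in the main branch's log.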

How to measure it

  • Leading indicator: Time from first conversation to a committed intent.md, read from Git history on the intent home, which records author and timestamp. The expectation is for this to fall from a multi-week elicitation and refinement cycle to hours.
  • Lagging indicator: The survival rate, or the share of intent.md files that the product owner accepts into Stage 2: Design rather than closes. The accept or reject decision is recorded as the merge of the artifact or the closed review. Additionally, count the changes to intent.md made after the first spec.md commit for the same change.
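
The indicators above reduce to a few lines of arithmetic once the timestamps are collected. A minimal sketch, in which lead time is summarized as a median and intents still under review are left out of the survival rate. The `IntentRecord` class, the function names, and the sample records are made up for illustration.

```python
from dataclasses import dataclass
from datetime import datetime
from statistics import median
from typing import Optional


@dataclass
class IntentRecord:
    """Hypothetical per-change record assembled from Git and review data."""
    first_conversation: datetime
    intent_commits: list[datetime]         # every commit touching intent.md
    decision: Optional[str] = None         # "accepted", "closed", or None if open
    first_spec_commit: Optional[datetime] = None


def median_lead_time_hours(records: list[IntentRecord]) -> float:
    """Leading indicator: first conversation to first intent.md commit."""
    return median(
        (min(r.intent_commits) - r.first_conversation).total_seconds() / 3600
        for r in records
    )


def survival_rate(records: list[IntentRecord]) -> Optional[float]:
    """Lagging indicator: accepted / (accepted + closed); None if none decided."""
    decided = [r for r in records if r.decision is not None]
    if not decided:
        return None
    return sum(r.decision == "accepted" for r in decided) / len(decided)


def post_spec_changes(record: IntentRecord) -> int:
    """Count intent.md commits made after the first spec.md commit."""
    if record.first_spec_commit is None:
        return 0
    return sum(c > record.first_spec_commit for c in record.intent_commits)


# Made-up sample data, not measurements.
records = [
    IntentRecord(datetime(2025, 1, 6, 9),
                 [datetime(2025, 1, 6, 13), datetime(2025, 1, 9, 10)],
                 "accepted", datetime(2025, 1, 8, 12)),
    IntentRecord(datetime(2025, 1, 7, 9), [datetime(2025, 1, 7, 11)], "closed"),
    IntentRecord(datetime(2025, 1, 8, 9), [datetime(2025, 1, 8, 15)]),
]

print(median_lead_time_hours(records))           # 4.0
print(survival_rate(records))                    # 0.5
print([post_spec_changes(r) for r in records])   # [1, 0, 0]
```

The median keeps one stalled idea from dominating the lead time, and excluding open reviews stops a review backlog from looking like a drop in quality.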