CI/CD integration and deployment

Lesson 12 · 6 min

Run Claude Code non-interactively inside the CI/CD pipeline, sandbox the execution so long-running agents run safely, expose deployment through MCP integrations, and rehearse the rollback paths before the agent ever needs them.

What changes

| Traditional | AI-native |
| --- | --- |
| Pipelines run deterministic scripts, and anything that needs judgment waits for a human: for example, triaging the flaky test, writing the changelog, or working out why the build broke. Deployment and rollback are runbooks a human follows under pressure. | Claude runs non-interactively inside the pipeline for the judgment steps, in a sandbox with scoped credentials. Deployment tooling is exposed to the agent through MCP, so the workflow that wrote and tested the change can also ship it and roll it back, inside gates the organization defines per environment. |

Getting started

  • Prerequisites: The "AI in the PR review loop" and "hooks as approval gates" plays, because the gates must exist before automation speeds changes through them.
  • Infrastructure: A CI platform with the claude-code-action installed, or any runner that can call claude -p; model access through the API, or Amazon Bedrock, Microsoft Foundry, or Vertex AI where traffic must stay on the organization's cloud agreement; MCP servers for the deployment targets; a sandbox profile for agent jobs with no standing production credentials.

How to execute it

  1. Start with read-only judgment steps. The platform engineer uses claude -p in a pipeline job to triage a failed build, summarize a flaky test, or draft the changelog.
  2. Add write steps behind the existing gates, for jobs such as fixing lint errors, updating generated docs, or addressing review comments through @claude mentions. Anything the agent writes arrives as a PR under branch protection, and the agent has no route to push to main.
  3. Sandbox the execution. Agent jobs run in containers under a network policy with short-lived, scoped tokens, and they hold no production credentials by default.
  4. Expose deployment through MCP. Deploy, status, and rollback become tools, scoped per environment, so the agent's deployment powers are an allowlist rather than a shell script with credentials.
  5. Tier the autonomy by environment. In development, the agent deploys freely. In staging, a release needs either an engineer's approval or an approved merge to main. In production, the agent prepares the release, the release manager authorizes it, and a hook enforces the gate.
  6. Make rollback the most rehearsed path in the pipeline: a single command that the agent can run and that is exercised regularly in staging. The "closing the loop" play (Stage 6: Maintain) calls this rollback when a control band is breached, so it has to be proven in advance.
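
The rollback rehearsal in step 6 can be sketched as a scheduled drill: release a candidate to staging, roll it back, and fail if the wrong version comes back or the rollback takes too long. This is a minimal sketch; `DeployTarget`, `FakeStaging`, `rehearse_rollback`, the version labels, and the time budget are all hypothetical stand-ins for your own deployment client.

```python
import time
from typing import Protocol


class DeployTarget(Protocol):
    """Hypothetical client interface for one environment."""

    def release(self, version: str) -> None: ...
    def rollback(self) -> str: ...


class FakeStaging:
    """Hypothetical in-memory target, used only to make the sketch runnable."""

    def __init__(self, live_version: str) -> None:
        self.history = [live_version]

    def release(self, version: str) -> None:
        self.history.append(version)

    def rollback(self) -> str:
        self.history.pop()  # drop the newest release
        return self.history[-1]  # the version that is live again


def rehearse_rollback(target: DeployTarget, known_good: str,
                      candidate: str, budget_s: float) -> float:
    """Release, roll back, and return the rollback time in seconds."""
    target.release(candidate)
    start = time.monotonic()
    live = target.rollback()
    elapsed = time.monotonic() - start
    if live != known_good:
        raise RuntimeError(f"rollback restored {live}, expected {known_good}")
    if elapsed > budget_s:
        raise RuntimeError(f"rollback took {elapsed:.1f}s, budget {budget_s}s")
    return elapsed


# Assumed values: version labels and a five-minute budget.
rehearse_rollback(FakeStaging("v1"), known_good="v1", candidate="v2", budget_s=300)
```

Raising an error makes the scheduled job fail visibly, so a broken rollback surfaces during a drill instead of during an incident.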

What it looks like

Pipeline step:

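```yaml
- name: Triage failed build
  if: failure()   # runs only when an earlier step in the job failed
  env:
    ANTHROPIC_API_KEY: ${{ secrets.ANTHROPIC_API_KEY }}   # model access only, no deploy tokens
  run: >
    claude -p "Read the build log at out/build.log. Identify the most
    likely cause, say whether the failure looks flaky or real, and write a
    three-line summary for the PR thread." >> triage.md
```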

The rest of this example is an insurer's customer portal, with deployment exposed as tools and one MCP server per environment. A rule that allows an MCP tool names the server and the tool, not the tool's arguments, so a separate server per environment is what lets an allowlist tell staging from production. The servers are configured in the project's .mcp.json:

```json
{
  "mcpServers": {
    "deploy-dev": {
      "type": "http",
      "url": "https://deploy.example.com/mcp/dev",
      "headers": { "Authorization": "Bearer ${DEPLOY_DEV_TOKEN}" },
      "timeout": 600000
    },
    "deploy-staging": {
      "type": "http",
      "url": "https://deploy.example.com/mcp/staging",
      "headers": { "Authorization": "Bearer ${DEPLOY_STAGING_TOKEN}" },
      "timeout": 600000
    },
    "deploy-prod": {
      "type": "http",
      "url": "https://deploy.example.com/mcp/prod",
      "headers": { "Authorization": "Bearer ${DEPLOY_PROD_TOKEN}" },
      "timeout": 600000
    }
  }
}
```
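
A toy model shows why the split into three servers matters. It assumes a rule matches only the `mcp__<server>__<tool>` name; `is_allowed`, the shared `deploy` server, and its `environment` argument are hypothetical, and this is not Claude Code's actual permission matcher.

```python
def tool_name(server: str, tool: str) -> str:
    """Build the name a permission rule refers to."""
    return f"mcp__{server}__{tool}"


def is_allowed(server: str, tool: str, arguments: dict, allowlist: set) -> bool:
    """Simplified model: the arguments are accepted but never inspected."""
    return tool_name(server, tool) in allowlist


# Hypothetical design A: one shared server, environment passed as an argument.
shared = {tool_name("deploy", "release")}
print(is_allowed("deploy", "release", {"environment": "prod"}, shared))  # True

# Design B: one server per environment, only staging on the allowlist.
split = {tool_name("deploy-staging", "release")}
print(is_allowed("deploy-staging", "release", {}, split))  # True
print(is_allowed("deploy-prod", "release", {}, split))  # False
```

With a shared server, the rule that permits a staging release also permits a production release; with split servers, the environment is part of the name the rule matches.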

Every server offers the same three tools:

| Tool | Input | Returns |
| --- | --- | --- |
| release | version, and in production a ticket | The release ID, once the rollout finishes |
| status | None | Waits until five minutes after the last release, then returns each endpoint's 5xx rate over that time |
| rollback | None | The version that is live again |

By default, Claude Code gives an HTTP server 60 seconds to start responding. Because status waits up to five minutes, each server has a timeout of ten minutes, written in milliseconds. The timeout also limits release and rollback, so raise it if either can take longer.
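
One way to keep the timeouts honest is a small check that compares each server's timeout with its slowest tool. In this sketch only the five-minute status wait and the 60-second default come from the text; the release and rollback durations, the 2x margin, and `short_timeouts` are assumptions.

```python
import json

# status (300 s) is from the tool table; release and rollback are assumed values.
LONGEST_CALL_S = {"release": 240, "status": 300, "rollback": 120}
DEFAULT_TIMEOUT_MS = 60_000  # applied here when a server sets no timeout


def short_timeouts(mcp_json: str, margin: float = 2.0) -> list:
    """Return the servers whose timeout is below margin x the slowest call."""
    needed_ms = max(LONGEST_CALL_S.values()) * 1000 * margin
    servers = json.loads(mcp_json)["mcpServers"]
    return sorted(
        name
        for name, config in servers.items()
        if config.get("timeout", DEFAULT_TIMEOUT_MS) < needed_ms
    )


sample = '{"mcpServers": {"deploy-dev": {}, "deploy-prod": {"timeout": 600000}}}'
print(short_timeouts(sample))  # ['deploy-dev']
```

With a 300-second slowest call and a 2x margin, the threshold is 600,000 ms, which matches the ten minutes configured for each server.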

The staging job runs on a push to main and pre-approves the staging server's three tools and no others. It holds the staging token only, so the other two servers get no valid token and refuse the job. This is the pipeline step for the staging job:

```yaml
- name: Release to staging and roll back if it is unhealthy
  env:
    ANTHROPIC_API_KEY: ${{ secrets.ANTHROPIC_API_KEY }}
    DEPLOY_STAGING_TOKEN: ${{ secrets.DEPLOY_STAGING_TOKEN }}   # no other environment's token
  run: >
    claude -p "Release version ${{ github.sha }} of the claims portal to staging,
    then call status. If the 5xx rate on any endpoint is over 1%, roll back.
    Finish with three lines for the release notes: what you released, what status
    reported, and whether you rolled back."
    --allowedTools "mcp__deploy-staging__release,mcp__deploy-staging__status,mcp__deploy-staging__rollback"
    --permission-mode dontAsk >> release-notes.md
```
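
The one-token rule could also be checked rather than trusted. This sketch would run in the same environment just before claude starts and stop the job if another environment's token is present. The variable names come from .mcp.json; `foreign_tokens` and the preflight step itself are hypothetical.

```python
import os
import sys
from typing import Mapping

# Token variable per environment, as referenced in .mcp.json.
TOKENS = {
    "dev": "DEPLOY_DEV_TOKEN",
    "staging": "DEPLOY_STAGING_TOKEN",
    "prod": "DEPLOY_PROD_TOKEN",
}


def foreign_tokens(job_environment: str, variables: Mapping[str, str]) -> list:
    """Hypothetical helper: list non-empty tokens that belong to other environments."""
    return sorted(
        name
        for environment, name in TOKENS.items()
        if environment != job_environment and variables.get(name)
    )


if __name__ == "__main__":
    leaked = foreign_tokens("staging", os.environ)
    if leaked:
        # A non-zero exit fails the job; only names are printed, never values.
        sys.exit(f"unexpected credentials in job: {', '.join(leaked)}")
```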

In dontAsk mode Claude Code denies any call that would otherwise prompt, so a deployment tool off the list is refused and the job never waits for an answer.
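
The rollback rule in the staging prompt is simple enough to state as code, which a later step could use to audit the agent's decision. This is a sketch that assumes status reports each rate as a fraction (0.01 is 1%); the endpoint paths and function names are hypothetical.

```python
def endpoints_over_limit(rates: dict, limit: float = 0.01) -> list:
    """Return endpoints whose 5xx rate is strictly over the limit."""
    return sorted(path for path, rate in rates.items() if rate > limit)


def decision_was_correct(rates: dict, rolled_back: bool) -> bool:
    """True when the agent rolled back exactly when the rule required it."""
    return rolled_back == bool(endpoints_over_limit(rates))


# Hypothetical status output: /claims breaches the limit, /quotes sits exactly on it.
status = {"/claims": 0.024, "/quotes": 0.01, "/login": 0.002}
print(endpoints_over_limit(status))  # ['/claims']
print(decision_was_correct(status, rolled_back=False))  # False
```

The comparison is strict because the prompt says "over 1%", so an endpoint at exactly 1% does not trigger a rollback.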

A single PreToolUse hook on the release tools makes the decision for each environment. It is written out in the "hooks as approval gates" play, and it gives three tiers:

| Environment | Tools on the allowlist | What happens to release | Who approves |
| --- | --- | --- | --- |
| Dev | release, status, rollback | The hook allows it | Nobody |
| Staging | release, status, rollback | The hook asks, or allows it from the pipeline on main | The engineer, or the approved merge |
| Production | status, rollback | Denied unless the hook allows it | The release manager, through the change ticket |
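
The three tiers might look like the sketch below, which is not the hook from that play. It assumes GitHub Actions environment variables identify the pipeline on main, that the production input field is named `ticket`, and that the script is registered with a `hook` argument. `ticket_approved` is a hypothetical lookup against the change-management system.

```python
import json
import os
import sys
from typing import Callable, Mapping


def decide(event: dict, env: Mapping[str, str],
           ticket_approved: Callable[[str], bool]) -> tuple:
    """Return (decision, reason) for one release call."""
    tool = event.get("tool_name", "")
    if tool == "mcp__deploy-dev__release":
        return "allow", "dev releases need no approval"
    if tool == "mcp__deploy-staging__release":
        # Assumption: the runner is GitHub Actions.
        from_main = (env.get("GITHUB_ACTIONS") == "true"
                     and env.get("GITHUB_EVENT_NAME") == "push"
                     and env.get("GITHUB_REF") == "refs/heads/main")
        if from_main:
            return "allow", "approved merge to main"
        return "ask", "staging release outside the main pipeline"
    if tool == "mcp__deploy-prod__release":
        ticket = event.get("tool_input", {}).get("ticket", "")  # assumed field name
        if ticket and ticket_approved(ticket):
            return "allow", f"authorized by ticket {ticket}"
        return "deny", "no approved change ticket"
    return "deny", f"unrecognized release tool: {tool}"


def render(decision: str, reason: str) -> str:
    """Format the decision as PreToolUse hook output."""
    return json.dumps({"hookSpecificOutput": {
        "hookEventName": "PreToolUse",
        "permissionDecision": decision,
        "permissionDecisionReason": reason,
    }})


if __name__ == "__main__" and sys.argv[1:] == ["hook"]:
    # Placeholder lookup that approves nothing until a real one replaces it.
    print(render(*decide(json.load(sys.stdin), os.environ, lambda ticket: False)))
```

Keeping `decide` free of I/O lets each row of the table become a unit test.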

In production, dontAsk mode still runs a call that a PreToolUse hook approves, so with release off the allowlist, the hook's allow decision is the only way through. Production therefore fails closed: if the hook fails to run, nothing approves the call and the release is denied. The rollback tool stays on the allowlist because it is a runbook approved in advance.
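
The fail-closed argument can be checked against a simplified model of the decision. `call_runs` is hypothetical, ignores deny rules and other permission sources, and assumes a hook that fails to run yields no decision, so the call falls back to the allowlist.

```python
from typing import Optional


def call_runs(tool: str, allowlist: set, hook_decision: Optional[str]) -> bool:
    """Simplified dontAsk model; None means the hook produced no decision."""
    if hook_decision == "allow":
        return True
    if hook_decision in ("deny", "ask"):
        return False  # dontAsk turns anything that would prompt into a denial
    return tool in allowlist  # no hook decision: only the allowlist is left


prod = {"status", "rollback"}
print(call_runs("release", prod, "allow"))  # True
print(call_runs("release", prod, None))  # False
print(call_runs("rollback", prod, None))  # True

# Counterexample: with release allowlisted, a failed hook would let it through.
print(call_runs("release", prod | {"release"}, None))  # True
```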

If the runner carries managed settings with allowManagedHooksOnly, the hook has to be defined in the managed settings, and with allowManagedMcpServersOnly the servers have to be on the managed allowlist. With allowManagedPermissionRulesOnly, Claude Code ignores --allowedTools, so the tools the job needs have to be allowed in the managed settings.
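
A preflight check can catch these three conflicts before a job fails on them. The three flag names come from the text; the layout of the `hooks`, `allowedMcpServers`, and `permissions.allow` entries is an assumption to verify against the settings reference, and `managed_gaps` is a hypothetical helper that matches names exactly.

```python
def managed_gaps(managed: dict, servers: list, tools: list) -> list:
    """List what the job needs but the managed settings do not provide."""
    gaps = []
    if managed.get("allowManagedHooksOnly"):
        # Checks only that some PreToolUse hook exists, not which one it is.
        if not managed.get("hooks", {}).get("PreToolUse"):
            gaps.append("hook: PreToolUse")
    if managed.get("allowManagedMcpServersOnly"):
        # Assumed shape: [{"serverName": "deploy-staging"}, ...]
        listed = {e.get("serverName") for e in managed.get("allowedMcpServers", [])}
        gaps += [f"server: {s}" for s in servers if s not in listed]
    if managed.get("allowManagedPermissionRulesOnly"):
        allowed = set(managed.get("permissions", {}).get("allow", []))
        gaps += [f"tool: {t}" for t in tools if t not in allowed]
    return gaps


settings = {
    "allowManagedPermissionRulesOnly": True,
    "permissions": {"allow": ["mcp__deploy-staging__status"]},
}
needed = ["mcp__deploy-staging__release", "mcp__deploy-staging__status"]
print(managed_gaps(settings, ["deploy-staging"], needed))
# ['tool: mcp__deploy-staging__release']
```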

Governance considerations

The governing principle is that the agent may act up to the production gate and cannot pass it. The controls below enforce this principle.

  • Branch protection turns anything the agent writes into a PR, with no direct path to main.
  • The production deploy hook blocks the release until a named release manager authorizes it. Each non-interactive run acts under the agent's own identity, so the pipeline log separates what the agent did from what the engineer who triggered it did.
  • Per-environment permission tiers set how much the agent may do on the way to the gate.

How to measure it

  • Leading indicator: The share of pipeline failures triaged without paging a human, taken from the CI/CD pipeline logs.
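  • Lagging indicator: DevOps Research and Assessment (DORA) measures (deployment frequency, lead time for changes, change failure rate, and time to restore service), computed from data the CI system and deployment tooling already emit.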
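
Both indicators reduce to simple arithmetic once the logs are exported. This sketch computes the leading indicator and two DORA measures, change failure rate and lead time; the record shapes, field names, and sample values are hypothetical.

```python
from dataclasses import dataclass
from datetime import datetime
from statistics import median


@dataclass(frozen=True)
class Deployment:
    """Hypothetical record exported from the deployment tooling."""
    committed_at: datetime
    deployed_at: datetime
    failed: bool  # needed a rollback or a fix in production


def triaged_without_page(paged: list) -> float:
    """Share of pipeline failures (one bool each) that did not page a human."""
    return paged.count(False) / len(paged) if paged else 0.0


def change_failure_rate(deployments: list) -> float:
    """Share of deployments that failed; expects a non-empty list."""
    return sum(d.failed for d in deployments) / len(deployments)


def median_lead_time_hours(deployments: list) -> float:
    """Median hours from commit to deployment; expects a non-empty list."""
    return median(
        (d.deployed_at - d.committed_at).total_seconds() / 3600 for d in deployments
    )


# Illustrative values only.
sample = [
    Deployment(datetime(2025, 1, 6, 9), datetime(2025, 1, 6, 11), False),
    Deployment(datetime(2025, 1, 7, 9), datetime(2025, 1, 7, 15), True),
]
print(triaged_without_page([False, False, True, False]))  # 0.75
print(change_failure_rate(sample))  # 0.5
print(median_lead_time_hours(sample))  # 4.0
```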