CLAUDE.md gives Claude the context a new joiner would need: conventions, commands, architecture, and the mistakes the team sees most often. Knowledge that used to sit in people's heads and on wikis becomes a file the agent reads at the start of every session. The whole team maintains it and revises it whenever a mistake is made.

Getting started

  • Prerequisites: None.
  • Infrastructure: A repo, Claude Code installed, and one engineer who knows the codebase well.

How to execute it

  1. Run /init in the repo. Claude generates a starting CLAUDE.md from what it finds.
  2. Cut the generated file down to what a new joiner would need on day one. Keep the build, test, and lint commands, the conventions that matter, and the things Claude keeps getting wrong.
  3. Check CLAUDE.md into Git at the repo root so the whole team shares one version and changes are reviewed like code.
  4. Update the file by a working rule: when Claude makes the same mistake twice, the correction goes into CLAUDE.md.
  5. Keep it under a page, because Claude reads all of it at the start of a session and anything stale takes up context for no benefit.
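The one-page limit in the last step is easier to hold if something checks it. This is a minimal sketch, assuming "a page" means at most 60 lines and 500 words. Both numbers and the size_problems helper are hypothetical, so pick limits that suit the team.

```python
from pathlib import Path

# Assumption: "under a page" is read as at most 60 lines and 500 words.
MAX_LINES = 60
MAX_WORDS = 500


def size_problems(text: str) -> list[str]:
    """Hypothetical helper: one message per exceeded limit, empty if the text fits."""
    problems = []
    lines = len(text.splitlines())
    words = len(text.split())
    if lines > MAX_LINES:
        problems.append(f"{lines} lines (limit {MAX_LINES})")
    if words > MAX_WORDS:
        problems.append(f"{words} words (limit {MAX_WORDS})")
    return problems


if __name__ == "__main__":
    path = Path("CLAUDE.md")  # run from the repo root
    if path.exists():
        found = size_problems(path.read_text(encoding="utf-8"))
        if found:
            # Passing a string to SystemExit prints it and exits with status 1.
            raise SystemExit("CLAUDE.md is too long: " + ", ".join(found))
```

Because it exits non-zero on failure, a script like this could run next to the lint step in CI, so that adding a correction prompts someone to cut an older line.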

What it looks like

This CLAUDE.md belongs to the repo for an insurer's customer portal. In it, claims-core is the older internal system that holds the claims, and intent/ is the directory that keeps the planning files for each change.

CLAUDE.md:

```markdown
# Claims portal
## Commands
- Build: make build
- Test: make test (unit), make itest (integration, needs docker)
- Lint: make lint (runs in CI; fix before pushing)
- Run: make run (portal on :3000, claims-api on :8000)
## Conventions
- claims-api is Python 3.12 and FastAPI. portal is TypeScript and React.
- Every endpoint needs a test in claims-api/tests.
- Dates cross the API as ISO 8601, never as formatted text.
## Architecture
- portal/ is the customer site, claims-api/ is its backend, and
  intent/ holds the intent.md, spec.md and plan.md for each change.
- Only claims-api talks to claims-core. The portal never calls it.
- claims-core allows 50 requests a second. Cache reads; never poll it.
## Things Claude gets wrong
- Do not log request or response bodies in claims-api; they can hold PII.
- Do not bump dependency versions; the platform team owns them.
```
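
A Commands section like this one goes stale when a make target is renamed or removed. One way to catch that is sketched here, assuming the targets are plain rules in a single Makefile at the repo root. The stale_commands helper and the sample Makefile are hypothetical.

```python
import re


def stale_commands(claude_md: str, makefile: str) -> list[str]:
    """Hypothetical helper: make targets named under "## Commands" with no rule."""
    # Read only the Commands section, so prose such as "make sure" elsewhere is ignored.
    section = re.search(
        r"^## Commands\n(.*?)(?=^## |\Z)", claude_md, re.MULTILINE | re.DOTALL
    )
    if section is None:
        return []
    named = set(re.findall(r"\bmake ([A-Za-z][\w-]*)", section.group(1)))
    # Assumption: one target per rule line. The lookahead skips := and ::= assignments.
    defined = set(
        re.findall(r"^([A-Za-z][\w-]*)[ \t]*:(?!:?=)", makefile, re.MULTILINE)
    )
    return sorted(named - defined)


doc = (
    "## Commands\n"
    "- Build: make build\n"
    "- Test: make test (unit), make itest (integration, needs docker)\n"
    "## Conventions\n"
)
# Hypothetical Makefile in which the itest rule has been removed.
sample_makefile = "build:\n\techo build\ntest: build\n\techo test\n"
print(stale_commands(doc, sample_makefile))  # prints ['itest']
```

The regular expressions are deliberately simple and would miss targets defined through includes or pattern rules.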

Governance considerations

CLAUDE.md is version controlled, so the instructions the agent works to are reviewable and auditable. Team conventions are applied through the file, changes to it are logged in Git history, and code owners approve those changes in PR review.
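
The code-owner approval can be sketched as a single CODEOWNERS rule, assuming the repo is hosted on GitHub. The team name is hypothetical.

```
# .github/CODEOWNERS (assumes GitHub; the team name is a hypothetical placeholder)
# The leading slash matches only the CLAUDE.md at the repo root.
/CLAUDE.md @example-org/portal-maintainers
```

On its own, the rule only requests a review from that team. Their approval blocks the merge once the branch's protection settings also require review from code owners.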

How to measure it

  • Leading indicator: How often Claude repeats a mistake CLAUDE.md should have caught. Track the resulting corrections to CLAUDE.md through its Git history.
  • Lagging indicator: Time to first merged PR for a new team member, taken from PR history.
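
Both indicators can be approximated with a short script. This sketch assumes that commits touching CLAUDE.md are a usable proxy for corrections, and that start dates and merge dates have already been exported from elsewhere. The function names, people, and dates are hypothetical.

```python
import subprocess
from collections import Counter
from datetime import date
from statistics import median
from typing import Optional


def claude_md_change_dates(repo: str = ".") -> list[date]:
    """Author dates of the commits that touched CLAUDE.md."""
    out = subprocess.run(
        ["git", "-C", repo, "log", "--date=short", "--format=%ad", "--", "CLAUDE.md"],
        capture_output=True, text=True, check=True,
    ).stdout
    return [date.fromisoformat(line) for line in out.splitlines()]


def changes_per_month(dates: list[date]) -> dict[str, int]:
    """Leading indicator proxy (assumption: one commit is roughly one correction)."""
    return dict(Counter(d.strftime("%Y-%m") for d in dates))


def median_days_to_first_merge(
    starts: dict[str, date], merges: list[tuple[str, date]]
) -> Optional[float]:
    """Lagging indicator: median days from start date to first merged PR."""
    days = []
    for person, start in starts.items():
        merged = [d for author, d in merges if author == person and d >= start]
        if merged:  # people with no merged PR yet are left out
            days.append((min(merged) - start).days)
    return median(days) if days else None


# Hypothetical data, for illustration only.
starts = {"ana": date(2025, 3, 3), "ben": date(2025, 3, 10)}
merges = [
    ("ana", date(2025, 3, 7)),
    ("ana", date(2025, 3, 12)),
    ("ben", date(2025, 3, 20)),
]
print(median_days_to_first_merge(starts, merges))  # prints 7.0
```

Inside a repo, changes_per_month(claude_md_change_dates()) gives the monthly count. Git history shows only that a correction was written, so counting actual repeats still depends on reviewers noting them.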