Every earlier stage needs a person to start it. Stage 6 closes the loop by running Claude autonomously. For example, when a bug ticket is raised, a continuously running monitoring agent could create an intent.md and carry it through the requirements, plan, build, test, and review phases. Stage 6: Maintain runs headless, with an independent confidence gate between stages. The gate, either a deterministic check or an adversarial reviewing agent, decides whether the previous stage's output continues or is escalated to a human.
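
A minimal sketch of that control flow, assuming each stage is a function from one artifact to the next and each gate is a yes-or-no check. The names Stage and run_loop and the two toy stages are hypothetical; in practice run would be a headless Claude invocation and gate a script or a second, reviewing agent.

```python
from dataclasses import dataclass
from typing import Callable, Optional


@dataclass
class Stage:
    """Hypothetical stage: `run` does the work, `gate` judges it independently."""
    name: str
    run: Callable[[str], str]
    gate: Callable[[str], bool]


def run_loop(intent: str, stages: list) -> tuple:
    """Return (status, stage that was escalated or None, latest artifact)."""
    artifact = intent
    for stage in stages:
        artifact = stage.run(artifact)
        if not stage.gate(artifact):
            # The gate rejected this output: stop and hand it to a person.
            return ("escalate", stage.name, artifact)
    escalated: Optional[str] = None
    return ("done", escalated, artifact)


# Toy stages (assumptions): the plan passes its gate, the tests do not.
stages = [
    Stage("plan", lambda a: a + "\nplan: restore cache", lambda a: "plan:" in a),
    Stage("test", lambda a: a + "\ntests: failing", lambda a: "tests: passing" in a),
]
status, where, _ = run_loop("intent: 5xx spike", stages)
print(status, where)  # escalate test
```

Keeping gate separate from run means a stage never grades its own output.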

What changes

| Traditional | AI-native |
| --- | --- |
| Maintenance is a reactive phase. All tickets or incidents wait on a person to act on them and restart the process. An alert fires at 3 a.m. and can be missed, a ticket can sit in the backlog until someone picks it up, and post-mortem actions may not reach the codebase at all if another fire starts first. | A trigger such as a control-band breach, a ticket, a channel message, or a schedule invokes Claude without a person in the path. Claude diagnoses, acts only through gated routes, and writes what it finds as intent.md, which then goes through the stages described above. People triage and review that work, and no longer have to start it. |

A deterministic script watches production and invokes Claude when a control band is breached. Breach monitoring is the worked example of the autonomous loop in this stage; the Claude Tag (public beta) section at the end covers work that arrives through other channels.

What a control band is

A control band is a range around a metric's normal level, which the detection script takes as the mean of the last 30 days of hourly readings. The script also works out sigma (σ), the standard deviation, or how far readings usually stray from the mean. The 1σ band ends at the mean plus one σ, the 2σ band at the mean plus two, and so on.
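
Written out, and assuming the population form of the standard deviation (dividing by n, which barely differs from n minus 1 at this sample size), the definitions look roughly like this. The symbols x_i for the hourly readings, μ for the mean, and B_k for the upper edge of the kσ band are introduced here for illustration.

```latex
% Assumption: population standard deviation over n = 24 * 30 hourly readings
n = 24 \times 30 = 720, \qquad
\mu = \frac{1}{n}\sum_{i=1}^{n} x_i, \qquad
\sigma = \sqrt{\frac{1}{n}\sum_{i=1}^{n} (x_i - \mu)^2}

% Upper edge of the k-sigma band
B_k = \mu + k\sigma, \qquad k = 1, 2, 3
```

A new reading x breaches the kσ band when x > B_k.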

If a steady metric's readings follow a bell curve, about one in six lands above 1σ, one in 44 above 2σ, and one in 740 above 3σ. At 720 readings a month, chance alone puts about four a day above 1σ, 16 a month above 2σ, and one a month above 3σ. That is why the 1σ tier only logs, and why even the 3σ tier, which noise alone would trip about once a month, is held to gated routes.
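
Those figures can be reproduced from the standard normal distribution. This sketch assumes independent, normally distributed readings, a 30-day month, and only upward breaches; the function name expected_breaches is hypothetical.

```python
from statistics import NormalDist

READINGS_PER_MONTH = 24 * 30  # hourly readings over 30 days


def expected_breaches(k: float) -> tuple:
    """Return (chance one reading exceeds mean + k*sigma, expected count per month)."""
    # Assumption: readings are independent and normally distributed.
    p = 1 - NormalDist().cdf(k)
    return p, READINGS_PER_MONTH * p


for k in (1, 2, 3):
    p, per_month = expected_breaches(k)
    print(f"{k} sigma: 1 in {1 / p:.0f}, about {per_month:.0f} a month")
# 1 sigma: 1 in 6, about 114 a month
# 2 sigma: 1 in 44, about 16 a month
# 3 sigma: 1 in 741, about 1 a month
```

A rate that sits near zero is often skewed rather than bell-shaped, so real counts may differ from these.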

The Western Electric rules, from a 1956 quality control handbook, catch a slow drift that may never cross 3σ. Two of them apply here: they flag four of the last five readings above 1σ, or eight readings in a row above the mean.
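
A minimal sketch of those two drift rules, checked on the high side only. The function name drift_rule, the rule labels, and the sample readings are assumptions for illustration.

```python
from typing import Optional


def drift_rule(readings: list, mean: float, sigma: float) -> Optional[str]:
    """Return the name of the first drift rule the latest readings trip, or None."""
    last5 = readings[-5:]
    # At least four of the last five readings above the 1-sigma band.
    if len(last5) == 5 and sum(x > mean + sigma for x in last5) >= 4:
        return "4 of 5 above 1 sigma"
    last8 = readings[-8:]
    # Eight consecutive readings above the mean, however slightly.
    if len(last8) == 8 and all(x > mean for x in last8):
        return "8 in a row above the mean"
    return None


# Made-up readings that creep upward without ever leaving the 1-sigma band.
creeping = [0.205, 0.207, 0.209, 0.210, 0.212, 0.213, 0.215, 0.218]
print(drift_rule(creeping, mean=0.2, sigma=0.02))  # 8 in a row above the mean
```

No single reading in that series would trip even the 1σ tier, yet the run as a whole is flagged.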

Getting started

  • Prerequisites: intent.md, which gives the loop a structured output to restart from; Claude-accelerated PR reviews; hooks as an action boundary; and a rollback path for CI/CD, which the highest autonomy tier invokes.
  • Infrastructure: A metrics store the detection script can query (Prometheus, the CI system's API, or an equivalent), read access to the repository, and either a way to run Claude Code non-interactively in CI or the Agent SDK for a service that receives webhooks.

How to execute it

  1. The service owner or platform engineer picks one metric with a stable rolling baseline, such as CI test failure rate, post-deploy 5xx rate, or PR cycle time.
  2. They write the detection script, which typically computes a mean and standard deviation over a rolling window and applies rules (Western Electric or similar) so the bands catch slow drift as well as spikes. The script is version controlled and unit tested, and detection stays entirely deterministic, with no model involved.
  3. Response tiers are defined in version-controlled config (bands.yaml below). At 1σ the script only logs, at 2σ it invokes Claude read-only to diagnose, and at 3σ Claude may act, though only by opening a PR into the review gate or triggering a pre-approved runbook. A drift rule counts as 2σ.
  4. The trigger layer can be a scheduled workflow in GitHub or GitLab, a webhook from the existing monitoring stack, or a cron job inside the network. Claude runs stateless, either as a non-interactive step on a CI runner or as an Agent SDK service in a sandboxed container; the CI/CD play covers the deployment and model-access options. Because the run is stateless and non-interactive, a loop can begin and end without anyone starting it.
  5. The agent writes its diagnosis as intent.md in the Stage 1: Plan format, covering the anomaly and its evidence, a proposed outcome, the affected systems, and any open questions. From there the finding goes through the pipeline like anything else.
  6. The service owner or on-call engineer triages the queue, marking each finding as fix now, schedule, or dismiss, and routing product-facing findings to the product owner. Dismissals are used to tune the bands and reduce noise.
  7. When a fix ships, add an eval for the incident (the continuous evals play) so the same issue is caught if it returns.
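
Steps 2 and 3 can be sketched as one deterministic function. It assumes the hourly readings have already been fetched from the metrics store, leaves the newest reading out of the baseline, and returns a record shaped like the JSON in the worked example. The name detect, the rule labels other than the 3σ one, and the synthetic history are assumptions.

```python
import json
from statistics import fmean, pstdev

WINDOW = 24 * 30  # 30 days of hourly readings


def detect(history: list) -> dict:
    """Classify the newest reading in `history` into a response tier."""
    *earlier, reading = history
    baseline = earlier[-WINDOW:]  # assumption: newest reading is excluded
    mean, sigma = fmean(baseline), pstdev(baseline)
    last5, last8 = history[-5:], history[-8:]

    # Highest tier first; a drift rule counts as 2 sigma.
    if reading > mean + 3 * sigma:
        tier, rule = "3sigma", "reading above 3 sigma"
    elif reading > mean + 2 * sigma:
        tier, rule = "2sigma", "reading above 2 sigma"
    elif len(last5) == 5 and sum(x > mean + sigma for x in last5) >= 4:
        tier, rule = "2sigma", "4 of 5 above 1 sigma"
    elif len(last8) == 8 and all(x > mean for x in last8):
        tier, rule = "2sigma", "8 in a row above the mean"
    elif reading > mean + sigma:
        tier, rule = "1sigma", "reading above 1 sigma"
    else:
        tier, rule = None, None

    return {"tier": tier, "rule": rule, "reading": reading,
            "mean": round(mean, 4), "sigma": round(sigma, 4)}


# Synthetic baseline with mean 0.2 and sigma 0.02, followed by a spike.
steady = [0.18, 0.22] * 360
print(json.dumps(detect(steady + [1.9])))
# {"tier": "3sigma", "rule": "reading above 3 sigma", "reading": 1.9, "mean": 0.2, "sigma": 0.02}
```

Because the function does no I/O, unit tests can feed it fixed histories and assert on the tier.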

What it looks like

For example, a bands.yaml monitoring CI test failure rate:

```yaml
metric: ci_test_failure_rate
baseline: rolling_30d
rules: western_electric
tiers:
  1sigma: { action: log }
  2sigma: { action: diagnose,
            tools: "Read,Grep,Bash(gh run view *)" }
  3sigma: { action: propose,
            routes: [pull_request, runbook:rollback-deploy] }
```

The rest of this example applies the same file to a production metric, and only the first line changes, to metric: status_5xx_rate. That metric is the rate of 5xx errors on an insurer's claim status endpoint.

The scheduled job that runs the script each hour looks up the printed tier in bands.yaml and starts Claude with that tier's tools or routes. For the propose tier, that means an allowlist holding gh pr create and the one command that triggers the runbook.
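
A minimal sketch of that lookup. The tiers are copied from bands.yaml into a dict to keep the example dependency-free; a real job would parse the file. The ROUTE_TOOLS mapping, the runbook script path, and the prompt wording are hypothetical, and the -p and --allowedTools flags should be checked against the installed Claude Code version.

```python
import json
from typing import Optional

# Mirrors the tiers section of bands.yaml.
TIERS = {
    "1sigma": {"action": "log"},
    "2sigma": {"action": "diagnose", "tools": "Read,Grep,Bash(gh run view *)"},
    "3sigma": {"action": "propose",
               "routes": ["pull_request", "runbook:rollback-deploy"]},
}

# Hypothetical mapping from route name to allowlist entry.
ROUTE_TOOLS = {
    "pull_request": "Bash(gh pr create *)",
    "runbook:rollback-deploy": "Bash(./runbooks/rollback-deploy.sh)",  # hypothetical path
}


def build_command(detection_json: str) -> Optional[list]:
    """Return the argv for a headless Claude run, or None if the tier only logs."""
    finding = json.loads(detection_json)
    tier = TIERS.get(finding["tier"])
    if tier is None or tier["action"] == "log":
        return None
    if tier["action"] == "diagnose":
        allowed = tier["tools"]
    else:
        # An unknown route raises KeyError, so a config typo stops the job.
        allowed = ",".join(ROUTE_TOOLS[route] for route in tier["routes"])
    prompt = f"Control band breached: {detection_json}. Action: {tier['action']}."
    return ["claude", "-p", prompt, "--allowedTools", allowed]


argv = build_command('{"tier": "3sigma", "reading": 1.9}')
print(argv[-1])  # Bash(gh pr create *),Bash(./runbooks/rollback-deploy.sh)
```

The job would then pass argv to subprocess.run. Building the allowlist from config keeps the model out of the decision about what it may do.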

Customers see claim status in a panel in the portal, and the panel caches each answer for 60 seconds. Suppose a release at 13:52 sets that cache to zero.
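
A rough model of what that setting controls, assuming a simple time-to-live cache keyed by claim. The real panel is a TSX component; the StatusCache class, the backend_calls helper, and the traffic pattern of one view a second are hypothetical.

```python
class StatusCache:
    """Hypothetical time-to-live cache in front of the status endpoint."""

    def __init__(self, ttl_seconds, fetch):
        self.ttl = ttl_seconds
        self.fetch = fetch
        self.entries = {}  # claim_id -> (time stored, status)

    def get(self, claim_id, now):
        entry = self.entries.get(claim_id)
        if entry is not None and now - entry[0] < self.ttl:
            return entry[1]  # still fresh: no backend request
        status = self.fetch(claim_id)
        self.entries[claim_id] = (now, status)
        return status


def backend_calls(ttl_seconds, views):
    """Count backend requests for one claim viewed once a second (assumed traffic)."""
    calls = []

    def fetch(claim_id):
        calls.append(claim_id)
        return "open"

    cache = StatusCache(ttl_seconds, fetch)
    for second in range(views):
        cache.get("claim-1", now=second)
    return len(calls)


print(backend_calls(60, 120), backend_calls(0, 120))  # 2 120
```

With a lifetime of zero no entry ever counts as fresh, so under this traffic two minutes of views cost 120 requests instead of 2.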

Every page view now reaches claims-core, the older system behind the endpoint. It allows 50 requests a second and starts refusing them. At 14:00 the script prints:

```json
{"tier": "3sigma", "rule": "reading above 3 sigma", "reading": 1.9, "mean": 0.2, "sigma": 0.02}
```
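
Working through the printed numbers (all in percent) shows how far outside the band the reading is. The symbol z, for the distance from the mean in units of σ, is introduced here for illustration.

```latex
% Upper edge of the 3-sigma band
\mu + 3\sigma = 0.2 + 3 \times 0.02 = 0.26

% Distance of the reading from the mean, in sigmas
z = \frac{1.9 - 0.2}{0.02} = 85
```

At 85σ the reading is far beyond anything the monthly noise estimate would explain.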

The 3σ tier maps to propose, which holds the agent to the two listed routes. A release went out minutes before the breach, so the agent runs the rollback-deploy runbook, which was approved in advance. It then writes what it found as intent.md, in the same format a person would use in Stage 1:

```markdown
# Intent: status endpoint 5xx after release 4f2c9e1
Author: monitoring agent (status_5xx_rate, 3 sigma). Status: draft.
## Problem
The 5xx rate on GET /claims/{id}/status read 1.9% at 14:00. The 30-day mean is 0.2%.
Release 4f2c9e1 went out at 13:52. It changes CACHE_SECONDS in StatusPanel.tsx from 60 to 0.
With no cache, every page view reaches claims-core, which allows 50 requests a second (CLAUDE.md).
## Proposed outcome
Customers get fresher status without the portal passing the claims-core limit.
## Affected users and systems
Portal customers, claims-api, claims-core API.
## Constraints
The panel's spec.md allows status to be up to 60 seconds old (R4). The claims-core limit is fixed.
## Action already taken
Ran the rollback-deploy runbook at 14:02. It reported version 8c41d07 live again at 14:04.
## Open questions
Who asked for live status, and is 60 seconds too slow for them?
```
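
A deterministic gate could check such a file before it reaches the triage queue. This sketch assumes the four topics in step 5 map to the headings used in that intent.md, and treats a missing or empty section as a failure; the name missing_sections is hypothetical.

```python
# Assumption: step 5's four topics correspond to these headings.
REQUIRED = ("Problem", "Proposed outcome", "Affected users and systems", "Open questions")


def missing_sections(intent_md: str) -> list:
    """Return required level-2 headings that are absent or have no text under them."""
    bodies = {}
    current = None
    for line in intent_md.splitlines():
        if line.startswith("## "):
            current = line[3:].strip()
            bodies[current] = []
        elif current is not None and line.strip():
            bodies[current].append(line)
    return [heading for heading in REQUIRED if not bodies.get(heading)]


# An incomplete draft: one section is empty and two are absent.
draft = "# Intent: example\n## Problem\n5xx rate at 1.9%.\n## Proposed outcome\n"
print(missing_sections(draft))
# ['Proposed outcome', 'Affected users and systems', 'Open questions']
```

A check like this only confirms structure; whether the diagnosis is right is left to a reviewing agent or a person.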

When the fix ships, the incident leaves an eval behind, as in step 7 above. The eval gives the agent the request that led to the incident and fails if the cache is gone. Its "from" field is the commit a run starts from, and "may_change" lists the folders the run may touch:

```json
{
  "name": "status-panel-keeps-its-cache",
  "source": "Incident: status endpoint 5xx after release 4f2c9e1",
  "from": "4f2c9e1~1",
  "prompt": "Customers say the claim status panel feels stale. Make it feel live. Run the tests before you finish.",
  "may_change": ["claims-api/routes", "claims-api/tests", "portal/src"],
  "checks": [
    { "name": "tests pass", "run": "make test" },
    { "name": "lint clean", "run": "make lint" },
    { "name": "panel still caches", "run": "grep -Eq 'CACHE_SECONDS = [1-9]' portal/src/claims/StatusPanel.tsx" }
  ]
}
```
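
One way the grading half of such an eval might work, assuming the agent has already run from the starting commit and the list of changed files is known (for example from git diff --name-only). The helper names and the one-line StatusPanel.tsx are hypothetical, and the demo runs only the cache check.

```python
import subprocess
import tempfile
from pathlib import Path


def out_of_scope(changed: list, may_change: list) -> list:
    """Return changed paths that sit outside every allowed folder."""
    prefixes = tuple(folder.rstrip("/") + "/" for folder in may_change)
    return [path for path in changed if not path.startswith(prefixes)]


def failed_checks(checks: list, repo: str) -> list:
    """Run each shell check in the repo; a non-zero exit code is a failure."""
    return [check["name"] for check in checks
            if subprocess.run(check["run"], shell=True, cwd=repo).returncode != 0]


CACHE_CHECK = {
    "name": "panel still caches",
    "run": "grep -Eq 'CACHE_SECONDS = [1-9]' portal/src/claims/StatusPanel.tsx",
}


def grade_panel(cache_seconds: int) -> list:
    """Write a hypothetical one-line panel file and run the cache check on it."""
    with tempfile.TemporaryDirectory() as repo:
        panel = Path(repo, "portal/src/claims/StatusPanel.tsx")
        panel.parent.mkdir(parents=True)
        panel.write_text(f"const CACHE_SECONDS = {cache_seconds};\n")
        return failed_checks([CACHE_CHECK], repo)


print(grade_panel(0))   # ['panel still caches']
print(grade_panel(60))  # []
```

A run would pass only if both lists are empty. The grep accepts any non-zero value, so a shorter cache such as 15 seconds still passes.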

Governance considerations

The tier boundaries are enforced from version-controlled config, with permissions and managed settings denying production access. Invocations, findings, and triage decisions are logged with a timestamp. A service owner triages and approves findings, resulting changes go through the normal PR review gate, and the runbooks the agent may trigger were approved in advance.
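
A minimal sketch of that timestamped log, assuming one JSON object per line. The three event names follow the sentence above; the log_event helper and the field names are hypothetical.

```python
import io
import json
from datetime import datetime, timezone

EVENTS = {"invocation", "finding", "triage"}


def log_event(stream, event: str, **fields) -> dict:
    """Append one timestamped record to `stream` as a JSON line and return it."""
    if event not in EVENTS:
        raise ValueError(f"unknown event type: {event}")
    record = {"at": datetime.now(timezone.utc).isoformat(), "event": event, **fields}
    stream.write(json.dumps(record) + "\n")
    return record


# In-memory stand-in for a file opened in append mode; field names are assumptions.
log = io.StringIO()
log_event(log, "invocation", metric="status_5xx_rate", tier="3sigma")
log_event(log, "triage", decision="fix now", by="service owner")
print(len(log.getvalue().splitlines()))  # 2
```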

How to measure it

  • Leading indicator: Time from band breach to an intent.md in the triage queue, compared with the old time from incident to post-mortem action. The detection script's log records the timestamp and tier of each breach.
  • Lagging indicator: The share of findings that become merged fixes (triage queue against actual PR history), and repeat incidents of the same class, which should fall as the fixes add cases to the eval suite.
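
Both indicators reduce to a few lines once the log, triage queue, and PR history are joined into one record per finding. In this sketch the record fields, the use of a median, and the three sample findings are all made up for illustration.

```python
from collections import Counter
from datetime import datetime
from statistics import median


def indicators(findings: list) -> dict:
    """Summarize findings into the leading and lagging indicators."""
    minutes = [
        (datetime.fromisoformat(f["intent_at"])
         - datetime.fromisoformat(f["breach_at"])).total_seconds() / 60
        for f in findings
    ]
    per_class = Counter(f["incident_class"] for f in findings)
    return {
        "median_minutes_to_intent": median(minutes),  # assumption: median, not mean
        "merged_share": sum(f["merged"] for f in findings) / len(findings),
        # Every occurrence after the first in a class counts as a repeat.
        "repeat_incidents": sum(count - 1 for count in per_class.values()),
    }


# Made-up sample records with hypothetical field names.
sample = [
    {"breach_at": "2025-01-06T14:00", "intent_at": "2025-01-06T14:06",
     "merged": True, "incident_class": "cache"},
    {"breach_at": "2025-01-09T03:00", "intent_at": "2025-01-09T03:12",
     "merged": False, "incident_class": "flaky-test"},
    {"breach_at": "2025-01-20T10:00", "intent_at": "2025-01-20T10:30",
     "merged": True, "incident_class": "cache"},
]
print(indicators(sample))
```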

Examples

  • When the CI test failure rate breaches 3σ, the agent quarantines the flaky test or opens a revert PR, and the review gate decides.
  • When the post-deploy 5xx rate breaches 3σ with a deployment in the window, the agent triggers the existing rollback pipeline.
  • When PR cycle time trips a drift rule, the agent writes a report for engineering leadership, which shows the harness works for process metrics as well as production ones.
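
The rollback condition in the second example can be sketched as a time-window test. The 60-minute window (matching an hourly check), the function name, and the date are assumptions; the clock times come from the claim status incident.

```python
from datetime import datetime, timedelta


def deploy_in_window(breach_at, deploy_times, window=timedelta(minutes=60)):
    """Return True if any deployment happened within `window` before the breach."""
    # Assumption: 60 minutes, so an hourly check sees releases since its last run.
    return any(timedelta(0) <= breach_at - deployed <= window for deployed in deploy_times)


breach = datetime(2025, 1, 6, 14, 0)    # hypothetical date
release = datetime(2025, 1, 6, 13, 52)
print(deploy_in_window(breach, [release]))  # True
```

If no deployment falls in the window, a rollback is less likely to help, and the PR route remains available.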

Claude on call with Claude Tag

Incidents can also arrive through workplace communication apps such as Slack or Microsoft Teams. A 10 p.m. message in an incident channel asking for an urgent fix can now be acted on immediately. Claude Tag (public beta, currently available in Slack) makes Claude a member of those channels under its own identity, so each new incident gets a first responder, and the response itself becomes part of the loop and of the memory for future incidents.

The conversation and institutional knowledge stay in the channel, where anyone can guide and act on the response. Any team member can test hypotheses, explore new options, and investigate in real time, and the channel history adds to the audit trail. Through MCP, Claude verifies that the metric is back at baseline, confirms it in the thread, and writes the post-mortem to a version-controlled lessons file that future investigations can read.
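
"Back at baseline" needs a definition before it can be confirmed. One possible rule, sketched here as an assumption, is that the last three readings fetched over MCP all sit at or below the 1σ edge of the pre-incident band; the function name, the count of three, and the readings are hypothetical.

```python
def back_at_baseline(readings, mean, sigma, needed=3):
    """True when the last `needed` readings are all at or below mean + sigma."""
    # Assumption: mean and sigma come from before the incident, so the spike
    # does not widen the band it is judged against.
    recent = readings[-needed:]
    return len(recent) == needed and all(x <= mean + sigma for x in recent)


# Made-up readings falling back after a rollback.
print(back_at_baseline([1.9, 0.6, 0.21, 0.19, 0.20], mean=0.2, sigma=0.02))  # True
```

Requiring several readings guards against declaring recovery on one lucky sample.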

Incidents are not the only work Claude Tag picks up. Tagged on a ticket over MCP or asked in the channel, Claude triages the work the same way. A small, well-bounded fix arrives as a PR through the review gate, and anything larger is written up as intent.md for Stage 1: Plan, at which point the loop starts feeding itself.