Closing thoughts
Models and harnesses have become more advanced, allowing organizations to transform not just how they produce code but the entire software development lifecycle. This transformation keeps human judgment central to the process and accounts for the governance and regulatory requirements of large enterprises.
This guide consolidated many of the best practices our Applied AI team puts to work for customers every day, and we hope you found it a practical, actionable resource.
Resources
The documentation below is what a platform team needs to set up the controls described in this guide, in roughly the order you would roll them out.
- Set up Claude Code for your organization (the admin decision map; start here)
- Settings reference and precedence, including every managed-only key
- Server-managed settings from the Claude admin console
- Permissions
- Sandboxing (OS-level filesystem and network isolation)
- Hooks guide and hooks reference
- Skills
- Plugins and private marketplaces (how skills and hooks are distributed organization-wide)
- Managed MCP (central control of the agent's tool surface)
- Enterprise deployment overview (Amazon Bedrock, Vertex AI, Microsoft Foundry)
- Enterprise network configuration
- Monitoring (OpenTelemetry) and the analytics dashboard
- Compliance API (Enterprise activity feed, chat retrieval and deletion)
- Security model