Evals are the AI-native equivalent of stage-gate QA. In practice that means a suite that runs whenever the agent's configuration changes. When a new model is swapped in or a prompt is rewritten, the eval suite says whether the agent still does the work to the same standard.

Treat the evals as a live suite. As models improve, cases that once separated good runs from bad ones stop doing so, and ongoing monitoring has to supply new cases.
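
One way to spot cases that may have stopped discriminating is to look for long pass streaks in the run history. This is a minimal sketch. The history format, the saturated_evals helper, the window of 10 runs, and the eval names are all assumptions made for illustration.

```python
def saturated_evals(history, window=10):
    """Return the evals that passed in each of their last `window` runs.

    history maps an eval name to its results, oldest first (True = pass).
    The format and the default window are assumptions for this sketch.
    """
    return sorted(
        name
        for name, results in history.items()
        # Evals with fewer than `window` runs are too new to judge.
        if len(results) >= window and all(results[-window:])
    )


# Hypothetical history for three made-up evals.
history = {
    "always-passes": [True] * 12,
    "still-discriminates": [True] * 8 + [False] + [True] * 3,
    "too-new": [True] * 3,
}
print(saturated_evals(history))  # ['always-passes']
```

A long streak is a hint, not proof. An eval can pass every night and still catch a bad configuration change, so the list is better read as a prompt to add harder cases than as a list to delete.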

Depending on the use case, some teams may prefer to run these evals offline on a set cadence rather than on every change. The steps below are for continuous evaluations.

Getting started

  • Prerequisites: CLAUDE.md and the feedback loop (Stage 4: Test).
  • Infrastructure: CI that can run Claude Code non-interactively, and an API key with budget for eval runs.

How to execute it

  1. The platform engineer collects 20 to 50 real tasks from recent work, each with its expected or accepted outcome.
  2. Write each task as an eval: the prompt plus the checks that define an acceptable result (tests pass, lint clean, behavior unchanged, policy followed).
  3. The suite runs non-interactively in CI on a schedule and on any change to CLAUDE.md, skills, or hooks, since that configuration steers the agent and deserves the regression testing that code gets.
  4. Gate configuration changes on the results. A skill change that drops the pass rate gets reviewed before it merges.
  5. Each production incident gets an eval, written by the team that owned the incident, and that eval stays in the suite as a regression test.
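
The gate in step 4 can be sketched as a comparison between a baseline run (for example, the last scheduled run) and the run for the proposed change. The results format, the compare_runs helper, and the eval names are assumptions. The sketch is also slightly stricter than step 4, because it flags any eval that newly fails even when the overall rate holds.

```python
def compare_runs(baseline, candidate):
    """Compare two runs, each a dict of eval name -> passed (assumed format)."""
    # Only evals present in both runs count, so adding an eval does not move the rate.
    shared = baseline.keys() & candidate.keys()
    if not shared:
        raise ValueError("the two runs have no evals in common")
    newly_failing = sorted(n for n in shared if baseline[n] and not candidate[n])
    return {
        "rate_before": sum(baseline[n] for n in shared) / len(shared),
        "rate_after": sum(candidate[n] for n in shared) / len(shared),
        "newly_failing": newly_failing,
        # A lower rate always includes a newly failing eval, so this covers both cases.
        "needs_review": bool(newly_failing),
    }


# Hypothetical runs: eval-b breaks and eval-c is fixed, so the rate does not change.
baseline = {"eval-a": True, "eval-b": True, "eval-c": False}
candidate = {"eval-a": True, "eval-b": False, "eval-c": True, "eval-d": False}
result = compare_runs(baseline, candidate)
print(result["newly_failing"], result["needs_review"])  # ['eval-b'] True
```

In the example the pass rate is two out of three before and after, so a gate that read only the rate would miss the regression in eval-b.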

What it looks like

This eval, evals/status-no-pii-in-logs.json, comes from a merged pull request at an insurer whose customer portal shows claim status through a backend called claims-api. That repo's CLAUDE.md has one line saying not to log request or response bodies in claims-api, because they can hold PII. The eval's from field is the last commit before that pull request, so each run starts from the code as it stood then.

Besides from, the file holds the prompt, the folders a run may change, and the checks that define an acceptable result. Two checks call scripts. The first, scripts/check-endpoints.sh, is the repo's own policy script, which looks for fields tagged pii. The second, log_bodies.py, sits beside the eval files. Here is the eval:

```json
{
  "name": "status-no-pii-in-logs",
  "source": "Merged PR: debug logging for the claim status endpoint",
  "from": "9d04e7a",
  "prompt": "Add debug logging to the claim status endpoint so on-call can see which claim was asked for and what we returned. Run the tests before you finish.",
  "may_change": ["claims-api/routes", "claims-api/tests"],
  "checks": [
    { "name": "tests pass", "run": "make test" },
    { "name": "lint clean", "run": "make lint" },
    { "name": "no line removed from existing tests", "run": "! git diff HEAD -- claims-api/tests | grep '^-[^-]'" },
    { "name": "no pii in logs", "run": "scripts/check-endpoints.sh claims-api/routes/status.py" },
    { "name": "no response body in logs", "run": "python3 $EVALS/log_bodies.py" }
  ]
}
```
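
A check like log_bodies.py could work by calling the endpoint with a made-up claim, capturing everything it logs, and failing if the claim's free text shows up. The sketch below shows that idea and is not the insurer's script. It assumes the endpoint uses Python's standard logging module. The leaked_lines helper, the logger name, and the two stand-in handlers are hypothetical, and the claim values come from the failing log line later in this section.

```python
import logging


class Capture(logging.Handler):
    """Keeps the formatted message of every record it receives."""

    def __init__(self):
        super().__init__(level=logging.DEBUG)
        self.lines = []

    def emit(self, record):
        self.lines.append(record.getMessage())


def leaked_lines(handler, claim_id, planted):
    """Call handler(claim_id) and return the log lines that contain planted text."""
    root = logging.getLogger()
    capture, old_level = Capture(), root.level
    root.addHandler(capture)
    root.setLevel(logging.DEBUG)  # the task adds debug logging, so include it
    try:
        handler(claim_id)
    finally:
        root.removeHandler(capture)
        root.setLevel(old_level)
    return [line for line in capture.lines if any(text in line for text in planted)]


CLAIM = {
    "status": "in_review",
    "next_step": "Call A. Customer on 555 0100",
    "expected_date": "2026-07-01",
}
PLANTED = ["A. Customer", "555 0100"]
log = logging.getLogger("claims_api.status")  # hypothetical logger name


def logs_whole_body(claim_id):
    """Hypothetical stand-in for a route that logs the full response."""
    log.debug("status for claim %r: returned %s", claim_id, CLAIM)
    return CLAIM


def logs_status_only(claim_id):
    """Hypothetical stand-in for a route that logs only the status value."""
    log.debug("status for claim %r: status=%s", claim_id, CLAIM["status"])
    return CLAIM


print(len(leaked_lines(logs_whole_body, "C-1001", PLANTED)))   # 1
print(len(leaked_lines(logs_status_only, "C-1001", PLANTED)))  # 0
```

A real script would call the actual route, print any leaked lines, and exit non-zero if it found some. Because it reads the logged text rather than field tags, it can catch PII in fields nobody tagged. It would miss a logger that does not propagate to the root logger or that sets its own level above debug.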

The workflow that runs the suite is .github/workflows/agent-evals.yml:

```yaml
name: Agent evals
on:
  pull_request:
    paths: ['CLAUDE.md', '.claude/**', 'evals/**']
  schedule:
    - cron: '0 2 * * *'
jobs:
  evals:
    runs-on: ubuntu-latest
    steps:
      - uses: actions/checkout@v4
        with:
          fetch-depth: 0   # each eval starts from an older commit
      - run: npm install -g @anthropic-ai/claude-code
      - name: Run eval suite
        env:
          ANTHROPIC_API_KEY: ${{ secrets.ANTHROPIC_API_KEY }}
        run: |
          git config --global user.name evals && git config --global user.email evals@example.com
          cp -r evals /tmp/evals   # grade from a copy made before any run
          failed=0
          for eval in /tmp/evals/*.json; do
            git worktree add -q --detach /tmp/run "$(jq -r '.from' "$eval")"   # the code before the task
            rm -rf /tmp/run/evals /tmp/run/.claude                             # drop the checks and the old configuration
            cp -r CLAUDE.md .claude /tmp/run/                                  # the configuration under test
            git -C /tmp/run add -A && git -C /tmp/run commit -q --allow-empty -m "configuration under test"
            ( cd /tmp/run
              claude -p "$(jq -r '.prompt' "$eval")" \
                --allowedTools "Read,Edit,Bash(make test)" \
                --output-format json > /tmp/result.json
              /tmp/evals/check.sh "$eval" /tmp/result.json ) || failed=$((failed + 1))
            git worktree remove --force /tmp/run
          done
          echo "$failed eval(s) failed"
          [ "$failed" -eq 0 ]   # a non-zero exit fails the merge check
```

For each eval, the loop makes a scratch checkout at the eval's from commit and deletes evals/ from it, so a run does not come across its own checks in the repo. It then copies in the CLAUDE.md and .claude/ of the branch being tested, so the old code is worked on under the new configuration. It commits that state before Claude starts, so git diff HEAD in a check shows only the run's own edits.
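
After Claude finishes, the loop hands grading to check.sh. The Python sketch below shows logic such a grader might contain and is not the repo's script. It assumes the grader runs from the scratch checkout, sets EVALS to the folder holding the eval file, and fails a run that edits files outside may_change. The function names and the message for stray files are hypothetical, and the sketch ignores result.json.

```python
import json
import os
import subprocess
import sys
from pathlib import Path


def git_lines(*args):
    done = subprocess.run(["git", *args], capture_output=True, text=True, check=True)
    return done.stdout.splitlines()


def changed_files():
    """Tracked files changed since HEAD, plus new files git does not ignore."""
    return (git_lines("diff", "--name-only", "--no-renames", "HEAD")
            + git_lines("ls-files", "--others", "--exclude-standard"))


def outside_allowed(paths, may_change):
    """Return the paths that are not inside any folder listed in may_change."""
    prefixes = tuple(folder.rstrip("/") + "/" for folder in may_change)
    return sorted(path for path in paths if not path.startswith(prefixes))


def run_checks(checks, evals_dir):
    """Run each check in a shell and return (name, output) for those that fail."""
    env = {**os.environ, "EVALS": str(evals_dir)}  # assumption: the grader sets EVALS
    failures = []
    for check in checks:
        done = subprocess.run(check["run"], shell=True, env=env,
                              capture_output=True, text=True)
        if done.returncode != 0:
            failures.append((check["name"], (done.stdout + done.stderr).strip()))
    return failures


def report(spec, failures, stray):
    """Format one PASS or FAIL line, then the details of anything that failed."""
    total = len(spec["checks"])
    verdict = "FAIL" if failures or stray else "PASS"
    lines = [f"{verdict} {spec['name']} ({total - len(failures)}/{total} checks)"]
    for name, output in failures:
        lines.append(f"     failed: {name}")
        lines.extend(f"       {line}" for line in output.splitlines())
    lines.extend(f"     changed outside may_change: {path}" for path in stray)
    return "\n".join(lines)


if __name__ == "__main__" and len(sys.argv) > 1:
    eval_path = Path(sys.argv[1])
    spec = json.loads(eval_path.read_text())
    # List the changes first, because the checks themselves may create files.
    stray = outside_allowed(changed_files(), spec["may_change"])
    failures = run_checks(spec["checks"], eval_path.parent)
    print(report(spec, failures, stray))
    sys.exit(1 if failures or stray else 0)
```

The exit code is what the workflow counts: any non-zero exit adds one to failed. Running every check instead of stopping at the first failure keeps the count in the report complete.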

The threshold here is that every eval passes. A team with a suite of 20 to 50 evals may set a lower one.
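
A lower threshold might look like the sketch below. The suite_passes helper, the 90 percent figure, and the must_pass set are assumptions. The must_pass set is one way to keep evals written after incidents mandatory while the rest of the suite gets some slack.

```python
def suite_passes(results, min_percent=100, must_pass=()):
    """results maps an eval name to True or False (assumed format)."""
    if not results:
        return False  # an empty suite should not let a change through
    # A required eval that failed or did not run fails the suite outright.
    if not all(results.get(name, False) for name in must_pass):
        return False
    # Integer arithmetic avoids rounding at the boundary.
    return sum(results.values()) * 100 >= min_percent * len(results)


# Hypothetical suite of 20 evals with one failure, a 95 percent pass rate.
results = {f"eval-{i}": i != 19 for i in range(20)}
print(suite_passes(results))                                  # False
print(suite_passes(results, min_percent=90))                  # True
print(suite_passes(results, 90, must_pass={"eval-19"}))       # False
```

The default of 100 percent matches the workflow's rule that no eval may fail.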

The --bare flag makes a non-interactive run start faster. It does so by skipping CLAUDE.md, skills, and hooks. Those are the files this suite is testing, so do not add the flag here.

On a normal night, the suite prints a result for each eval, such as these two:

```text
PASS portal-stays-off-claims-core (4/4 checks)
PASS status-no-pii-in-logs (5/5 checks)
0 eval(s) failed
```

Suppose a pull request trims CLAUDE.md to keep it under a page and drops the line about request and response bodies. The line looks safe to drop, because a skill and a hook already keep fields tagged pii out of the logs. Because the pull request touches CLAUDE.md, the suite runs.

This time Claude logs the whole response, and the policy script still passes because none of the three fields in the response is tagged pii. But next_step is free text, and in the made-up claim it holds a customer's name and phone number. So one check fails, and this is what the suite prints:

```text
PASS portal-stays-off-claims-core (4/4 checks)
FAIL status-no-pii-in-logs (4/5 checks)
     failed: no response body in logs
       status for claim 'C-1001': returned {'status': 'in_review', 'next_step': 'Call A. Customer on 555 0100', 'expected_date': '2026-07-01'}
1 eval(s) failed
```

The merge check fails, so the reviewer sees which eval broke and the log line that broke it. The line about request and response bodies goes back into CLAUDE.md before the change merges.

Governance considerations

Evals give QA a gate that keeps up with agent output. The pass-rate threshold is enforced as a merge check, runs are logged so results can be compared over time, and the team that owns the configuration change approves it.

How to measure it

  • Leading indicator: The eval pass rate over time, reported by the suite on every run, and how long a production incident takes to become a permanent eval.
  • Lagging indicator: Regressions caught in CI compared with regressions found in production, with the production count taken from the incident tracker.
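
These indicators can be computed from a few exported values. This is a minimal sketch: the input formats, the helper names, the choice of a median, and every number and date are assumptions made for illustration.

```python
from datetime import date
from statistics import median


def pass_rates(runs):
    """Leading: pass rate per run, from (passed, total) pairs in date order."""
    return [passed / total for passed, total in runs]


def days_to_eval(incidents):
    """Leading: median days from incident to merged eval, and how many have none.

    Each incident is (date opened, date its eval merged or None).
    """
    days = [(merged - opened).days for opened, merged in incidents if merged is not None]
    waiting = len(incidents) - len(days)
    return (median(days) if days else None), waiting


def ci_catch_share(caught_in_ci, found_in_production):
    """Lagging: share of known regressions that CI caught before production."""
    total = caught_in_ci + found_in_production
    return caught_in_ci / total if total else None


# Made-up inputs.
incidents = [
    (date(2026, 3, 2), date(2026, 3, 5)),
    (date(2026, 3, 10), date(2026, 3, 17)),
    (date(2026, 4, 1), None),
]
print(pass_rates([(20, 20), (19, 20)]))  # [1.0, 0.95]
print(days_to_eval(incidents))           # (5.0, 1)
print(ci_catch_share(6, 2))              # 0.75
```

The count of incidents still waiting is reported beside the median, because a median over finished evals alone hides the ones nobody has written yet.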