Always give Claude a way to verify its own work, whether through tests, a build, or a screenshot diff. The session can then catch and fix its own mistakes before an engineer sees them.

The feedback loop is not the same as a verifier subagent (Stage 3: Build). The feedback loop runs throughout the task, as many times as the work requires. The verifier subagent is one way to package the final check: it runs in a fresh context window once the session believes the work is done, so the verdict is not colored by the assumptions that produced the code.
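
The difference is easier to see as control flow. This is a minimal sketch, not how Claude Code is implemented: check, revise, verify, and the round limit are hypothetical stand-ins for running the tests, the session's next edit, the verifier subagent, and a stopping rule.

```python
from typing import Callable, Optional


def feedback_loop(
    work: str,
    check: Callable[[str], Optional[str]],  # hypothetical: None on pass, else failure text
    revise: Callable[[str, str], str],      # hypothetical: the session's next edit
    max_rounds: int = 5,                    # assumed limit, not from the playbook
) -> str:
    """Check and revise repeatedly until the check passes."""
    failure = check(work)
    rounds = 0
    while failure is not None:
        if rounds == max_rounds:
            raise RuntimeError(f"still failing after {rounds} rounds: {failure}")
        work = revise(work, failure)
        failure = check(work)
        rounds += 1
    return work


def run_task(spec, draft, check, revise, verify):
    """Run the loop as often as needed, then run the verifier exactly once."""
    work = feedback_loop(draft, check, revise)
    # The verifier sees only the spec and the finished work, not the loop's history.
    return work, verify(spec, work)


# Toy stand-ins: each revision resolves one TODO marker.
result = run_task(
    spec="done done",
    draft="TODO TODO",
    check=lambda w: "unfinished TODO" if "TODO" in w else None,
    revise=lambda w, failure: w.replace("TODO", "done", 1),
    verify=lambda spec, w: w == spec,
)
print(result)  # ('done done', True)
```

Passing the verifier nothing but the spec and the result is this sketch's stand-in for the fresh context window.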

What changes

  • Traditional: The signal that code works arrives late. CI minutes later, a tester days later, production weeks later. With an agent producing the code, a late signal means a person has to check all of its output, and that person becomes the bottleneck.
  • AI-native: The session is given a way to check its own work before a person sees it. Run the tests, run the build, take the screenshot. Claude iterates until the check passes, so what reaches the engineer has already passed it. Setting the loop up falls to the engineer running the session, and the steps below are written for them.

Getting started

  • Prerequisites: None.
  • Infrastructure: A test suite and a build that each run locally with one command. For UI work, Claude also needs a way to see the result, either a browser tool or a screenshot utility wired in via MCP.
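
If the checks do not yet run with one command, a small wrapper can get them there. This is a sketch assuming a Python project that uses pytest; the src directory, the APP_ENV variable, the check.py filename, and the --run flag are hypothetical and stand in for your own steps and environment knowledge.

```python
import os
import subprocess
import sys

# Hypothetical steps: replace with the sequence your team runs by hand today.
STEPS = [
    [sys.executable, "-m", "compileall", "-q", "src"],
    [sys.executable, "-m", "pytest", "-q"],
]


def run_checks(steps):
    """Run each command in order and return the first non-zero exit code, or 0."""
    # Hypothetical variable: environment knowledge lives here, not in someone's head.
    env = {**os.environ, "APP_ENV": "test"}
    for command in steps:
        print("$", " ".join(command), flush=True)
        result = subprocess.run(command, env=env)
        if result.returncode != 0:
            return result.returncode  # stop early so the failure is the last output
    return 0


# --run is this sketch's own flag, so the checks start only when asked for.
if __name__ == "__main__" and "--run" in sys.argv:
    sys.exit(run_checks(STEPS))
```

A make test target could then call python check.py --run, and the non-zero exit code gives Claude an unambiguous pass or fail signal.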

How to execute it

  1. If checking the work today takes a sequence of commands and some environment knowledge, wrap it in a single target such as make test or npm test that exits non-zero on failure.
  2. In the Commands section of CLAUDE.md, list each command with an example of healthy output.
  3. State a target and make it quantifiable so Claude can check the work without asking you, for example: "All tests in test_status.py pass," "the screenshot matches the attached mock," or "the endpoint returns 200 with the new field."
  4. For bug fixes, write the failing test first. Ask Claude to reproduce the bug as a test, run it, and confirm it fails for the reason you expect. Commit that test. Only then ask Claude to make it pass without editing the test, with the test-file hook from the final step enforcing the restriction. A test that existed before the fix, and that the agent couldn't rewrite, is proof the bug is gone.
  5. For UI work, close the loop with a visual check. Give Claude a browser or screenshot tool, give it the mock, and let it iterate. Implement, screenshot, compare, and adjust. Two or three rounds is normal, and the result should improve with each one.
  6. Make verification part of "done." The instruction lives in CLAUDE.md: "Run the tests before reporting a task complete, and show the output."
  7. Finally, protect the loop itself, because an agent fixing code must not be able to weaken the check on that code. A hook that blocks edits to test files during a fix task does this. Without a hook, check the diff in review and reject any change that touches a test.
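
Step 4 asks for more than a red test: it has to fail for the reason you expect, not because of a typo or a missing import. One possible way to check that mechanically is sketched here. The function name and the two toy commands are hypothetical, and matching on a substring of the output is an assumption that suits assertions with distinctive messages.

```python
import subprocess
import sys


def fails_for_expected_reason(test_command, expected_text):
    """Return True only if the command fails and its output names the expected cause."""
    result = subprocess.run(test_command, capture_output=True, text=True)
    output = result.stdout + result.stderr
    return result.returncode != 0 and expected_text in output


# Hypothetical stand-ins for a real test command such as a single pytest invocation.
reproduces_bug = [sys.executable, "-c",
                  "assert int(2.9) == 3, 'truncated instead of rounded'"]
broken_test = [sys.executable, "-c", "import module_that_does_not_exist"]

expected = "truncated instead of rounded"
print(fails_for_expected_reason(reproduces_bug, expected))  # True
print(fails_for_expected_reason(broken_test, expected))     # False: red, but unrelated
```

Commit the test only when this check returns True, since a test that fails for an unrelated reason says nothing about the bug.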
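
The visual check in step 5 can be made quantifiable in the sense of step 3 by reducing "matches the mock" to a number. The sketch uses a plain per-pixel comparison, which is one simple choice among several. It assumes both images are already decoded into rows of RGB tuples, and the tolerance and threshold values are illustrative assumptions.

```python
def diff_ratio(screenshot, mock, tolerance=8):
    """Return the fraction of pixels where any channel differs by more than tolerance."""
    if [len(row) for row in screenshot] != [len(row) for row in mock]:
        raise ValueError("screenshot and mock must have the same dimensions")
    total = sum(len(row) for row in mock)
    if total == 0:
        raise ValueError("images must not be empty")
    changed = sum(
        any(abs(a - b) > tolerance for a, b in zip(shot_pixel, mock_pixel))
        for shot_row, mock_row in zip(screenshot, mock)
        for shot_pixel, mock_pixel in zip(shot_row, mock_row)
    )
    return changed / total


def matches_mock(screenshot, mock, max_ratio=0.01):
    """Pass when at most max_ratio of the pixels differ (assumed threshold: 1%)."""
    return diff_ratio(screenshot, mock) <= max_ratio


WHITE, BLUE = (255, 255, 255), (0, 0, 255)
mock = [[WHITE, WHITE], [WHITE, BLUE]]
screenshot = [[WHITE, WHITE], [WHITE, WHITE]]  # toy 2x2 image missing the blue pixel
print(diff_ratio(screenshot, mock))    # 0.25
print(matches_mock(screenshot, mock))  # False
```

Reporting the ratio after each round shows whether the result is actually improving. The tolerance is there to absorb small rendering differences such as slight color shifts.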

What it looks like

CLAUDE.md verification block:

```markdown
## Verifying your work

- Build: make build (must finish with "Build succeeded")
- Test: make test (all green; never skip or delete a failing test)
- Lint: make lint (zero warnings)

Run all three before reporting any task complete, and paste the output.
If a test fails, fix the code, not the test.
```
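
"Fix the code, not the test" is only an instruction until a hook enforces it. A minimal sketch of the test-file hook from step 7 follows. It assumes it is registered as a PreToolUse hook on the file-editing tools, that the event arrives as JSON on stdin with tool_input.file_path, and that exit code 2 blocks the call and returns stderr to Claude; confirm that contract against the current hooks documentation. The FIX_TASK variable, the --hook flag, and the test naming patterns are hypothetical.

```python
import json
import os
import sys
from fnmatch import fnmatch
from pathlib import PurePosixPath

# Hypothetical naming conventions: adjust to your repository.
TEST_PATTERNS = ("test_*.py", "*_test.py", "*.test.ts")


def is_test_file(path):
    """Match files under a tests directory or with a test-style filename."""
    p = PurePosixPath(path.replace("\\", "/"))
    return "tests" in p.parts[:-1] or any(fnmatch(p.name, pat) for pat in TEST_PATTERNS)


def decide(event, fix_task):
    """Return (exit_code, message); exit code 2 is assumed to block the tool call."""
    path = event.get("tool_input", {}).get("file_path", "")
    if fix_task and is_test_file(path):
        return 2, f"Blocked: {path} is a test file. Fix the code, not the test."
    return 0, ""


# --hook is this sketch's own flag, so stdin is read only when run as a hook.
if __name__ == "__main__" and "--hook" in sys.argv:
    # FIX_TASK=1 is a hypothetical switch the engineer sets before a fix session.
    code, message = decide(json.load(sys.stdin), os.environ.get("FIX_TASK") == "1")
    if message:
        print(message, file=sys.stderr)
    sys.exit(code)
```

A hook on the editing tools does not see a test rewritten through a shell command, so checking the diff in review is still worthwhile.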

Governance considerations

  • What is enforced: Verification before a task is reported done, and the block on the agent editing test files during a fix, both implemented as hooks where the organization wants them guaranteed.
  • What the evidence is: The literal output of make test, the build log, or the screenshot diff that Claude ran and pasted, so the evidence comes from the toolchain.
  • Where it is logged: In the session transcript, and in the PR's check run, where the reviewer and any later auditor can both see it. The OpenTelemetry export leaves out prompts, responses, and tool output by default. If the organization's observability stack needs that evidence too, review the content logging settings, which can capture sensitive data and truncate long output.
  • Who approves: The code owner reviewing the PR, who can concentrate on intent and risk because the mechanical evidence is already attached.
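
Where verification before "done" has to be guaranteed, one option is a hook that runs the checks when the session tries to finish. This sketch assumes a Stop hook that receives JSON on stdin with a stop_hook_active flag, and that exit code 2 keeps the session working and returns stderr to Claude; confirm both against the current hooks documentation. The commands are the three from the CLAUDE.md verification block, and the --hook flag is hypothetical.

```python
import json
import subprocess
import sys

COMMANDS = [["make", "build"], ["make", "test"], ["make", "lint"]]


def gate(event, commands):
    """Return (exit_code, message); exit code 2 is assumed to block the stop."""
    # Assumed flag: set when the session is already continuing because of a Stop hook.
    # Allowing the stop here avoids an endless loop on a check that cannot pass.
    if event.get("stop_hook_active"):
        return 0, ""
    for command in commands:
        result = subprocess.run(command, capture_output=True, text=True)
        if result.returncode != 0:
            # Hand back the toolchain's literal output, not a summary of it.
            return 2, f"{' '.join(command)} failed:\n{result.stdout}{result.stderr}"
    return 0, ""


# --hook is this sketch's own flag, so stdin is read only when run as a hook.
if __name__ == "__main__" and "--hook" in sys.argv:
    code, message = gate(json.load(sys.stdin), COMMANDS)
    if message:
        print(message, file=sys.stderr)
    sys.exit(code)
```

Because the loop guard lets the next stop through, this version forces one more attempt rather than guaranteeing a green result, and the PR's check run remains the backstop.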

How to measure it

  • Leading indicator: First-pass CI success rate for agent-written changes, computed from data the CI system already records.
  • Lagging indicators: Review time per PR (from the PR metadata), which should fall once the tests catch what reviewers used to catch, and change failure rate (from the incident tracker).
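
The three measures reduce to simple ratios once the CI, PR, and incident data are joined per change. In this sketch the record fields are hypothetical and the sample values are made up for illustration. Using the median for review time, and counting failures per merged PR rather than per deployment, are both simplifying assumptions.

```python
from dataclasses import dataclass
from statistics import median


@dataclass
class MergedPR:
    """Hypothetical record joined from CI, PR metadata, and the incident tracker."""
    agent_written: bool
    first_ci_passed: bool
    review_hours: float
    caused_incident: bool


def indicators(prs):
    """Compute the leading and lagging indicators; None when there is no data."""
    agent = [pr for pr in prs if pr.agent_written]
    return {
        # Leading: share of agent-written PRs whose first CI run passed.
        "first_pass_ci_rate": (
            sum(pr.first_ci_passed for pr in agent) / len(agent) if agent else None
        ),
        # Lagging: the median keeps one stalled review from skewing the trend.
        "median_review_hours": median(pr.review_hours for pr in prs) if prs else None,
        # Lagging: approximated per merged PR rather than per deployment.
        "change_failure_rate": (
            sum(pr.caused_incident for pr in prs) / len(prs) if prs else None
        ),
    }


# Made-up sample values, for illustration only.
sample = [
    MergedPR(True, True, 2.0, False),
    MergedPR(True, False, 6.0, True),
    MergedPR(False, True, 5.0, False),
    MergedPR(False, True, 3.0, False),
]
print(indicators(sample))
# {'first_pass_ci_rate': 0.5, 'median_review_hours': 4.0, 'change_failure_rate': 0.25}
```

Computing these over a fixed window, such as each month, shows whether the lagging numbers follow the leading one.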