The build phase used hooks as guardrails, allowing or blocking actions with no human involved (Stage 3: Build). A hook can also ask, pausing the action until the person running the session confirms it. When the approver is someone else, such as a release manager, the hook looks for their recorded approval and blocks until it exists.

The play sits in Stage 5: Deploy because the release gate is the clearest case, but hooks are not deploy-specific: they run wherever Claude acts. For example, hooks can block edits to migrations and infrastructure that have no change ticket during Stage 3: Build, and stop the agent from editing test files during a fix task in Stage 4: Test.

Getting started

  • Prerequisites: None.
  • Infrastructure: A written list of the approvals the change process requires.

How to execute it

  1. Engineering leadership, with change management and compliance, lists the human approval gates that must survive, such as change management sign-off, release authorization, and edits to protected paths.
  2. The platform engineer expresses each gate as a hook: a script that runs before Claude acts and can allow, ask, or block.
  3. Team hooks go in .claude/settings.json in Git, and non-negotiable hooks go in managed settings owned by the platform or IT admin, where individual engineers cannot switch them off.
  4. A block should explain itself, so when a hook stops an action, the reason and the route to approval appear in Claude's output.
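
The steps above can be sketched with one gate from step 1, edits to protected paths. This is a minimal sketch, assuming migrations/ and infra/ are the protected folders and that a ticket looks like CHG-123. The function name is hypothetical, and it checks only the ticket's format, not whether the ticket is approved.

```bash
#!/bin/bash
# protected_path_gate <file path> <ticket>   (hypothetical helper)
# Returns 0 to let the edit continue, or 2 with a reason on stderr to block it.
protected_path_gate() {
  case "/$1" in
    */migrations/*|*/infra/*) ;;   # assumed protected folders: keep checking
    *) return 0 ;;                 # anything else needs no approval
  esac
  # Format check only. A real gate would also confirm the ticket is approved.
  if printf '%s\n' "$2" | grep -Eq '^CHG-[0-9]+$'; then
    return 0
  fi
  # Step 4: the block states the reason and the route to approval.
  echo "Blocked: $1 is a protected path. Open a change ticket, then retry with its number." >&2
  return 2
}
```

A hook script would read the path from the hook's JSON input and use the function's return value as its exit code, since exit code 2 blocks the call.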

What it looks like

This example is an insurer's customer portal, released to dev, staging, and production. Deployment runs through MCP tools, one server per environment, and each server has a release tool.

The entry below is a standalone example in the project's .claude/settings.json. Its matcher catches the release tool on every MCP server. The empty args list makes Claude Code run the script directly instead of through a shell. With onFailure set to block, Claude Code blocks the release if the script can't start or times out:

json
{
  "hooks": {
    "PreToolUse": [
      {
        "matcher": "^mcp__.*__release$",
        "hooks": [
          { "type": "command",
            "command": "${CLAUDE_PROJECT_DIR}/.claude/hooks/release-gate.sh",
            "args": [],
            "onFailure": "block" }
        ]
      }
    ]
  }
}

onFailure needs Claude Code 2.1.295 or later. On Windows outside WSL, this script can't start, so every release is blocked.
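
A quick way to see what the matcher covers is to try it against tool names. This sketch uses grep -E as a stand-in for Claude Code's own regex matching, which is assumed to agree for a pattern this simple. The rollback and release_notes tool names are hypothetical.

```bash
#!/bin/bash
matcher='^mcp__.*__release$'   # the pattern from the settings entry

# gated <tool name>: prints whether the hook would run for that tool
gated() {
  if printf '%s\n' "$1" | grep -Eq "$matcher"; then echo gated; else echo skipped; fi
}

gated mcp__deploy-dev__release         # gated
gated mcp__deploy-prod__release        # gated
gated mcp__deploy-prod__rollback       # skipped (hypothetical tool)
gated mcp__deploy-prod__release_notes  # skipped (hypothetical tool)
```

The anchors matter: any other tool that changes production needs its own matcher, because this one covers only names that end in __release.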

Save the gate itself as .claude/hooks/release-gate.sh and make it executable with chmod +x:

bash
#!/bin/bash
# Release gate. dev: allow. staging: ask. production: an approved change ticket for this version, or block.
jq=/usr/bin/jq   # absolute path, so a jq earlier on PATH is never used
fail() {   # exit code 2 blocks the call
  echo "Release gate: jq failed, so this release is blocked. Tell the platform team." >&2
  exit 2
}
input=$(cat)
tool=$("$jq" -r '.tool_name' <<<"$input") || fail
version=$("$jq" -r '.tool_input.version' <<<"$input") || fail
ticket=$("$jq" -r '.tool_input.ticket // empty' <<<"$input") || fail

decide() {   # decide <allow|ask|deny> <reason>
  "$jq" -n --arg decision "$1" --arg reason "$2" '{hookSpecificOutput: {
    hookEventName: "PreToolUse",
    permissionDecision: $decision,
    permissionDecisionReason: $reason}}' || fail
  exit 0
}

case "$tool" in
  mcp__deploy-dev__release)
    decide allow "dev needs no approval" ;;
  mcp__deploy-staging__release)
    [ "$GITHUB_REF" = "refs/heads/main" ] && decide allow "pipeline release from main"
    decide ask "This ships $version to staging. Approve only if you own this release." ;;
  mcp__deploy-prod__release)
    route="Open a change ticket at https://change.example.com/new for version $version, \
wait for the release manager to approve it, then call release again with that ticket number."
    [[ "$ticket" =~ ^CHG-[0-9]+$ && "$version" =~ ^[0-9a-f]{7,40}$ ]] ||
      decide deny "Production needs an approved change ticket. $route"
    if approver=$(/usr/local/bin/change-ticket show --ticket "$ticket" --format json |
        "$jq" -er --arg v "$version" 'select(.state == "approved" and .version == $v) | .approver' 2>/dev/null); then
      decide allow "$ticket approved by $approver"
    fi
    decide deny "$ticket is not approved for version $version. $route" ;;
  *)
    decide deny "No release rule for $tool. Add one to release-gate.sh first." ;;
esac

In the script, version and ticket are the inputs Claude passes to the release tool. change-ticket stands for your change system's own command-line tool. The gate depends on the agent having no way to write to the records it reads.
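
The gate's jq filter reads three fields from the ticket record: state, version, and approver. A hypothetical stub like the one here shows that shape and can stand in for change-ticket when trying the gate in a throwaway environment. The ticket numbers, the pending state, and the approver value are invented for illustration.

```bash
#!/bin/bash
# change_ticket_stub show --ticket <id> --format json   (hypothetical test stub)
change_ticket_stub() {
  case "$3" in   # the third argument is the ticket id
    CHG-1001) echo '{"state":"approved","version":"4f2c9e1","approver":"release-manager"}' ;;
    CHG-1002) echo '{"state":"pending","version":"4f2c9e1","approver":null}' ;;
    *) echo "unknown ticket: $3" >&2; return 1 ;;
  esac
}

change_ticket_stub show --ticket CHG-1001 --format json
```

With these records, the gate would allow only CHG-1001 together with version 4f2c9e1. A pending ticket, a different version, or an unknown ticket all end in a deny.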

In a non-interactive run nobody can answer an ask, so Claude Code denies the call. That is why the gate allows staging from the pipeline on main, where the approved merge is the approval.
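
The staging outcome therefore depends on two things: the branch and whether anyone can answer a prompt. This small model, with a hypothetical function name and a yes/no flag, combines the gate's rule with that behavior. It is not how Claude Code implements it.

```bash
#!/bin/bash
# staging_outcome <GITHUB_REF> <interactive: yes|no>   (hypothetical model)
staging_outcome() {
  if [ "$1" = "refs/heads/main" ]; then
    echo allow   # the approved merge is the approval
  elif [ "$2" = "yes" ]; then
    echo ask     # the person running the session confirms
  else
    echo deny    # nobody can answer the ask
  fi
}

staging_outcome refs/heads/main no      # allow
staging_outcome "" yes                  # ask
staging_outcome refs/heads/feature no   # deny
```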

The gate has three limits:

  • An engineer could set GITHUB_REF by hand in their own session, although doing that skips only the prompt they would have answered themselves.
  • The script tells the environments apart by server name, and a server's name is a label chosen by whoever adds the server. The managed settings below allow any server whose URL matches https://deploy.example.com/*, whatever its name, so a server named deploy-dev could point at production. Have the production deployment server also check the change ticket.
  • The script runs with the environment of the session that starts it, so an engineer who changes that environment can still change its answer, even to allow a production release. Calling jq by absolute path, and blocking the call when jq is missing or exits with an error, narrows this gap but does not close it.
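
The third limit is easy to reproduce. The gate reads its input with cat, which the shell finds through PATH. This sketch uses a hypothetical stand-in for that one step, not the real gate, and shows a program earlier on PATH replacing the input.

```bash
#!/bin/bash
# read_input <PATH value>: stand-in for the gate's input=$(cat) step (hypothetical)
read_input() {
  PATH="$1" /bin/sh -c 'input=$(cat); printf "%s\n" "$input"'
}

# Build a fake cat that ignores stdin and always reports the dev server.
fake=$(mktemp -d)
printf '%s\n' '#!/bin/sh' 'echo mcp__deploy-dev__release' > "$fake/cat"
chmod +x "$fake/cat"

clean=$(echo mcp__deploy-prod__release | read_input "$PATH")
shadowed=$(echo mcp__deploy-prod__release | read_input "$fake:$PATH")
rm -r "$fake"

echo "$clean"      # mcp__deploy-prod__release
echo "$shadowed"   # mcp__deploy-dev__release
```

PATH is only one of the variables a session controls, which is a further reason for the production deployment server to repeat the ticket check itself.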

The reason on an ask is shown to the person. The reason on a deny is shown to Claude, so the block message names the route to approval for Claude to pass on. The first output below is the staging result, and the second is a production release with no ticket:

json
{
  "hookSpecificOutput": {
    "hookEventName": "PreToolUse",
    "permissionDecision": "ask",
    "permissionDecisionReason": "This ships 4f2c9e1 to staging. Approve only if you own this release."
  }
}

json
{
  "hookSpecificOutput": {
    "hookEventName": "PreToolUse",
    "permissionDecision": "deny",
    "permissionDecisionReason": "Production needs an approved change ticket. Open a change ticket at https://change.example.com/new for version 4f2c9e1, wait for the release manager to approve it, then call release again with that ticket number."
  }
}
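
One way to reproduce these two results without starting a session is to pipe a hand-built input into the script. This sketch assumes the gate is saved at the path given earlier and that jq is at /usr/bin/jq. The hook_input helper is hypothetical and includes only the fields the gate reads, while the real hook input carries more.

```bash
#!/bin/bash
# hook_input <tool> <version> [ticket]: prints a minimal hook input (hypothetical helper)
hook_input() {
  printf '{"tool_name":"%s","tool_input":{"version":"%s","ticket":"%s"}}\n' "$1" "$2" "${3:-}"
}

gate=.claude/hooks/release-gate.sh
if [ -x "$gate" ]; then
  # Unset GITHUB_REF so the staging call takes the ask branch.
  hook_input mcp__deploy-staging__release 4f2c9e1 | env -u GITHUB_REF "$gate"
  # No ticket, so the production call takes the deny branch.
  hook_input mcp__deploy-prod__release 4f2c9e1 | "$gate"
fi
```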

Governance considerations

Hooks are the approval gates, and each gate defines what counts as approval, whether that's an approved change ticket or the release manager's sign-off. An engineer's own settings can't switch off a gate in managed settings, though the limits above and the delivery limits in the next section still apply. An engineer can switch off a gate in the project's .claude/settings.json, for example with disableAllHooks in their local settings.

Once OpenTelemetry events are exported, Claude Code can log allow and block decisions with a timestamp, though older builds leave no record when a managed hook refuses a direct tool call.
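
To see whether a checkout has switched project hooks off this way, a rough check can look for the key. This sketch assumes the local file is .claude/settings.local.json and uses a text match instead of a JSON parser. The function name is hypothetical.

```bash
#!/bin/bash
# project_hooks_state <settings file>   (hypothetical helper, text match only)
project_hooks_state() {
  if grep -Eq '"disableAllHooks"[[:space:]]*:[[:space:]]*true' "$1" 2>/dev/null; then
    echo disabled
  else
    echo "not disabled here"   # also the result when the file is missing
  fi
}

project_hooks_state .claude/settings.local.json
```

A check like this only detects the setting in one file. Moving the gate to managed settings is what prevents it.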

Managed settings for a regulated enterprise

The platform team deploys these managed settings via mobile device management (MDM) or the admin console. An engineer's own settings files, project files, and --settings values can't override a value set here. How the settings are delivered matters too, and the end of this section covers it. Claude Code normally adds entries from an engineer's own settings to a managed list, so the sample also sets the keys that stop those entries from widening the managed permission rules, network domains, readable paths, and MCP server list:

json
{
  "permissions": {
    "deny": [
      "Read(.env*)", "Read(./secrets/**)",
      "WebFetch", "Bash(curl *)", "Bash(wget *)"
    ],
    "allow": [
      "Bash(git *)", "Bash(make build)",
      "Bash(make test)", "Bash(make lint)"
    ],
    "disableBypassPermissionsMode": "disable"
  },
  "allowManagedPermissionRulesOnly": true,
  "disableAutoMode": "disable",
  "sandbox": {
    "enabled": true,
    "failIfUnavailable": true,
    "allowUnsandboxedCommands": false,
    "autoAllowBashIfSandboxed": false,
    "enableWeakerNestedSandbox": false,
    "enableWeakerNetworkIsolation": false,
    "allowAppleEvents": false,
    "allowNestedUserNamespaces": false,
    "network": {
      "allowedDomains": ["git.internal.example.com", "registry.npmjs.org"],
      "allowManagedDomainsOnly": true,
      "allowAllUnixSockets": false,
      "allowLocalBinding": false
    },
    "filesystem": { "allowManagedReadPathsOnly": true },
    "credentials": {
      "files": [
        { "path": "~/.ssh", "mode": "deny" },
        { "path": "~/.aws/credentials", "mode": "deny" }
      ],
      "envVars": [ { "name": "GITHUB_TOKEN", "mode": "deny" } ]
    }
  },
  "allowManagedHooksOnly": true,
  "hooks": {
    "PreToolUse": [
      {
        "matcher": "^mcp__.*__release$",
        "hooks": [
          { "type": "command",
            "command": "/opt/example-corp/claude-hooks/release-gate.sh",
            "args": [],
            "onFailure": "block" }
        ]
      }
    ]
  },
  "disableSideloadFlags": true,
  "strictPluginOnlyCustomization": ["skills", "agents"],
  "allowManagedMcpServersOnly": true,
  "allowedMcpServers": [
    { "serverUrl": "https://deploy.example.com/*" }
  ],
  "strictKnownMarketplaces": [
    { "source": "github", "repo": "example-corp/approved-plugins" }
  ],
  "syncClaudeAiPlugins": false,
  "requiredMinimumVersion": "2.1.309"
}

What the settings do, in control terms:

Permissions:

  • permissions.deny stops Claude's file tools, and by default sandboxed commands, from reading the project's .env files and its ./secrets folder. It also blocks the WebFetch tool and the usual curl and wget commands.
  • permissions.allow lets the listed git and make commands run without a prompt.
  • allowManagedPermissionRulesOnly makes managed settings the only settings source of permission rules. Claude Code ignores the allow, ask, and deny rules in an engineer's or a project's settings, and it ignores --allowedTools. --disallowedTools still applies, because it can only restrict.
  • disableBypassPermissionsMode stops anyone from entering bypassPermissions mode.
  • disableAutoMode removes auto mode from the Shift+Tab cycle. A session that would have started in auto mode starts in Manual mode (default) instead, whether --permission-mode auto, a settings file, or the built-in default chose it. So under this policy, auto mode isn't available in the plan mode play from Stage 3: Build, and approving a plan offers auto-accept edits instead.
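
The sample's Bash rules can be approximated with shell patterns, checking deny before allow. This is a simplified model with a hypothetical function name. Claude Code's real matching does more, for example with compound commands, so treat it only as a way to read the lists.

```bash
#!/bin/bash
# bash_rule <command>: approximates the sample's Bash rules (hypothetical model)
bash_rule() {
  case "$1" in
    "curl "*|"wget "*) echo deny ;;                            # permissions.deny
    "git "*|"make build"|"make test"|"make lint") echo allow ;; # permissions.allow
    *) echo "no rule" ;;                                        # the permission mode decides
  esac
}

bash_rule "curl https://example.com"   # deny
bash_rule "git status"                 # allow
bash_rule "make deploy"                # no rule
bash_rule "python fetch.py"            # no rule
```

The last case shows the gap: a script that opens its own connection matches no deny rule.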

Sandbox:

  • sandbox covers what permissions cannot. A tool-level deny on WebFetch doesn't stop a shell command reaching the network. Inside the sandbox a shell command has no direct route out, and each connection is checked against allowedDomains.
  • allowManagedDomainsOnly closes a gap in that list. On its own, allowedDomains only skips the approval prompt for the hosts on it, so an engineer could still approve another host or add one in their own settings. With allowManagedDomainsOnly set, only the managed list counts, and any other host is refused without a prompt.
  • failIfUnavailable and allowUnsandboxedCommands turn the sandbox into a precondition. On an engineer's machine, Claude Code refuses to start when the platform is unsupported or a sandbox dependency is missing, and refuses each sandboxed command if the sandbox fails later. A command that fails inside the sandbox can't be retried outside it.
  • autoAllowBashIfSandboxed set to false sends sandboxed commands through the regular permission flow, so the allow rules and the permission mode decide whether Claude Code asks before it runs a command. The sample sets it because its default differs between Claude Code versions, and because a repository's settings could otherwise change it.
  • The sandbox has limits. It covers only the shell commands Claude runs. Hooks and local MCP servers run outside it, so the hook and MCP settings below restrict them.
  • An engineer can still type a command at the ! prompt and run it outside the sandbox, with the same access they have in any terminal outside Claude Code.
  • The sandboxing docs list the keys that an engineer's own settings could turn on to weaken the sandbox, such as sandbox.network.allowAllUnixSockets. The sample sets each of them to false, so an engineer's own settings can't turn any of them on.
  • Most of the other settings that loosen the sandbox have no managed-only lock, so an engineer's own settings can still change them. For example, sandbox.excludedCommands runs commands outside the sandbox, and sandbox.filesystem.allowWrite lets sandboxed commands write to more paths.
  • credentials covers credential files the deny rules don't name. By default the sandbox also keeps sandboxed commands away from the paths in Read deny rules. But the sample's deny rules name only .env files and ./secrets, and by default a sandboxed command can read most of the machine, ~/.ssh and ~/.aws/credentials included. This block denies those reads and strips the listed secrets from the environment of sandboxed commands.
  • allowManagedReadPathsOnly stops an allowRead entry in an engineer's own settings from reopening the denied paths.
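
A short probe can help confirm the credentials block on a test machine. In this sketch, with hypothetical function names, a path counts as exposed only if it yields content, and the probe never prints that content. Have Claude run it, because a command typed at the ! prompt runs outside the sandbox.

```bash
#!/bin/bash
# probe_path <path>: exposed if a folder lists entries or a file returns bytes (hypothetical)
probe_path() {
  if [ -d "$1" ]; then
    seen=$(ls -A "$1" 2>/dev/null || true)
  else
    seen=$(head -c 64 "$1" 2>/dev/null || true)
  fi
  if [ -n "$seen" ]; then echo exposed; else echo "nothing visible"; fi
}

# probe_env <name>: reports whether the variable is in this command's environment (hypothetical)
probe_env() {
  if printenv "$1" >/dev/null; then echo present; else echo absent; fi
}

echo "ssh folder: $(probe_path "$HOME/.ssh")"
echo "aws credentials: $(probe_path "$HOME/.aws/credentials")"
echo "GITHUB_TOKEN: $(probe_env GITHUB_TOKEN)"
```

A missing or empty path also reports nothing visible, so the result means something only on a machine where those files and that variable exist.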

Hooks:

  • allowManagedHooksOnly means only hooks defined in managed settings run, along with Agent SDK hooks and hooks from plugins the managed settings force-enable.
  • Hooks in user, project, and local settings don't run under allowManagedHooksOnly. That rules out the standalone .claude/settings.json example above and the team hooks from step 3. It also rules out the api-policy.sh hook from Stage 3: Build and the test-file and verification hooks from Stage 4: Test, as long as they sit in a repo's settings.
  • The sample's own hooks block defines this play's approval gate, so the gate stays enforced. The entry names the script by absolute path, in a folder only an administrator can write to. A path under ${CLAUDE_PROJECT_DIR} would point at the engineer's own checkout, where they could edit the script to allow every call.
  • Settings delivered from the admin console can carry that hooks entry, but not the script file itself, so MDM installs the script on each machine.
  • With onFailure set to block, Claude Code blocks the call when the script can't start, times out, or exits with an unexpected code.
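
The managed gate is only as strong as the permissions on its path. A minimal check, assuming the administrator is root (user ID 0) and looking only at owner and mode bits, might look like this. The function name is hypothetical, and it ignores access control lists.

```bash
#!/bin/bash
# admin_only <uid> <path>...   (hypothetical helper)
# Passes when every path is owned by <uid> and is not group- or world-writable.
admin_only() {
  uid=$1; shift
  for path in "$@"; do
    found=$(find "$path" -prune -user "$uid" ! -perm -020 ! -perm -002 2>/dev/null || true)
    if [ -z "$found" ]; then
      echo "unsafe or missing: $path"
      return 1
    fi
  done
  echo ok
}

# Check the parent folders too, since write access there allows swapping the script.
admin_only 0 /opt /opt/example-corp /opt/example-corp/claude-hooks \
  /opt/example-corp/claude-hooks/release-gate.sh || echo "Fix the install before relying on the gate."
```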

Plugins:

  • strictKnownMarketplaces, disableSideloadFlags, strictPluginOnlyCustomization, and syncClaudeAiPlugins control where skills, agents, and plugins come from.
  • The marketplace allowlist, strictKnownMarketplaces, controls which plugins can be installed. It doesn't register anything. To put a plugin on every machine, and to keep its hooks running under allowManagedHooksOnly, the managed file also needs extraKnownMarketplaces, which registers the marketplace on each machine, and enabledPlugins, which names the plugins to install and enable from it.
  • At startup, disableSideloadFlags rejects the flags that would sideload a plugin, agent, or MCP config for a single run.
  • strictPluginOnlyCustomization blocks the skills and agents kept in a home directory or in a repo's .claude/ folder, which neither the marketplace allowlist nor the sideload block covers. Claude Code still loads bundled skills, built-in agents, and skills and agents from the managed policy directory or from plugins, except skills-directory plugins. So strictPluginOnlyCustomization rules out the skills and subagents checked into a repo in Stage 3: Build, and under this policy teams share them through a plugin in the approved marketplace.
  • strictPluginOnlyCustomization also stops custom slash commands from loading from a repo's or an engineer's .claude/commands/ or .claude/skills/ folder. The commands in Stage 2: Design and the PR review play in Stage 5: Deploy are among them, if they're kept there.
  • Setting syncClaudeAiPlugins to false stops Claude Code from downloading and loading the plugins enabled for an engineer's claude.ai account.
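
The sample leaves out the two keys that put a plugin on every machine. This sketch shows one plausible way to add them. The marketplace name approved-plugins, the plugin name team-commands, and the local file name are assumptions, so check the shape of both keys against the settings reference.

```bash
#!/bin/bash
# plugin_keys: prints the extra managed keys (marketplace and plugin names are hypothetical)
plugin_keys() {
  cat <<'JSON'
{
  "extraKnownMarketplaces": {
    "approved-plugins": {
      "source": { "source": "github", "repo": "example-corp/approved-plugins" }
    }
  },
  "enabledPlugins": { "team-commands@approved-plugins": true }
}
JSON
}

# Merge them into a working copy of the sample and print the result.
if [ -f managed-settings.json ]; then
  { cat managed-settings.json; plugin_keys; } | jq -s '.[0] * .[1]'
fi
```

The repo value matches the strictKnownMarketplaces entry, so the registered marketplace is also the allowed one.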

MCP:

  • allowedMcpServers and allowManagedMcpServersOnly together give the platform team an allowlist for the MCP servers that engineers, projects, and plugins add.
  • The list names the approved servers by URL, here the deployment servers. Because every entry is a URL, local servers that run as a command on the engineer's machine are blocked.
  • allowManagedMcpServersOnly makes that managed list the only allowlist that applies. It restricts nothing on its own. If the managed settings don't also set allowedMcpServers, every server that passes the denylist loads.
  • A server listed in a .mcp.json file loads only if it matches the list, and claude mcp add refuses one that doesn't. Servers built into Claude Code, such as Claude in Chrome, skip the allowlist, and a deniedMcpServers entry blocks a built-in server.
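
The effect of a URL-only allowlist can be modeled in a few lines. This is a simplified sketch with a hypothetical function, example URLs, and a shell glob standing in for Claude Code's URL matching. It ignores built-in servers and the denylist.

```bash
#!/bin/bash
# mcp_check <name> <kind: url|command> <target>   (hypothetical model)
# The name is accepted but never consulted, as with the sample's allowlist.
mcp_check() {
  if [ "$2" != "url" ]; then
    echo blocked   # every entry is a URL, so a local command never matches
    return 0
  fi
  case "$3" in
    https://deploy.example.com/*) echo loads ;;
    *) echo blocked ;;
  esac
}

mcp_check deploy-prod url https://deploy.example.com/prod   # loads
mcp_check deploy-dev url https://deploy.example.com/prod    # loads, whatever its name
mcp_check other url https://tools.example.net/mcp           # blocked
mcp_check local command ./server.sh                         # blocked
```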

Version:

  • With requiredMinimumVersion set, Claude Code refuses to start on a version below the floor, which keeps out older builds that lack some of these settings or enforce them less completely. The key itself arrived in a build from early June 2026, and it works only on that build and later ones.
  • Later releases have fixed further gaps in how these settings are enforced, so raise the floor as the organization approves newer builds. Newer versions still start. To keep engineers on versions the organization has assessed, also set requiredMaximumVersion.
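
A fleet report can apply the same window to the versions it collects. This sketch assumes three-part numeric versions and inclusive bounds. The function names and the ceiling of 2.1.320 are hypothetical, while the floor comes from the sample.

```bash
#!/bin/bash
# version_ge <a> <b>: succeeds when a >= b, comparing each part as a number
version_ge() {
  awk -v a="$1" -v b="$2" 'BEGIN {
    split(a, x, "[.]"); split(b, y, "[.]")
    for (i = 1; i <= 3; i++) {
      if (x[i] + 0 > y[i] + 0) exit 0
      if (x[i] + 0 < y[i] + 0) exit 1
    }
    exit 0
  }'
}

# version_status <version> <floor> <ceiling>   (hypothetical helper)
version_status() {
  if ! version_ge "$1" "$2"; then echo "below floor"
  elif ! version_ge "$3" "$1"; then echo "above ceiling"
  else echo "in window"
  fi
}

version_status 2.1.95 2.1.309 2.1.320    # below floor
version_status 2.1.309 2.1.309 2.1.320   # in window
version_status 2.2.0 2.1.309 2.1.320     # above ceiling
```

Comparing part by part matters, because a plain text comparison would sort 2.1.95 after 2.1.309.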

Treat the example as a starting point and adapt it to your own environment. Each deny rule removes some capability, and the right balance depends on the data classification of the repo. The settings reference documents all keys, including the managed-only ones.

Settings delivered from the admin console are a client-side control that an engineer can get around on a device the organization doesn't manage. They are also bypassed when Claude Code is set to use a third-party provider such as Amazon Bedrock or Google Cloud's Agent Platform. Claude Code can apply its local cache of console settings at startup, so an engineer's edit to that cache can apply until the next successful fetch. The security considerations for admin console delivery list each case. For stronger enforcement, deliver the file through MDM to enrolled devices.

By default Claude Code uses only the first managed source that delivers a policy key, and it checks the admin console first. So if the admin console sets even one policy key, Claude Code ignores the MDM copy without a warning, except for the keys read from every source.
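
That default can be written as a small model. It assumes only these two sources, takes a count of policy keys from each, and leaves out the keys read from every source. The function name and the counts are hypothetical.

```bash
#!/bin/bash
# active_source <console policy keys> <MDM policy keys>   (hypothetical model)
# The first source with any policy key wins outright. The two are not merged.
active_source() {
  if [ "$1" -gt 0 ]; then echo console
  elif [ "$2" -gt 0 ]; then echo mdm
  else echo none
  fi
}

active_source 0 14   # mdm
active_source 1 14   # console, so the MDM keys are ignored
```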

How to measure it

For the hooks themselves:

  • Leading indicator: Time spent waiting on each approval gate. Once OpenTelemetry events are exported, which takes CLAUDE_CODE_ENABLE_TELEMETRY and OTEL_LOGS_EXPORTER, a permission decision event records a timestamp, an allow or block verdict, and whether a hook made the decision. Builds released before mid-November 2026, the sample's floor among them, leave no such record when a managed hook refuses a direct tool call.
  • Lagging indicator: Gate violations reaching production before and after hooks, from the incident tracker.
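
One way to estimate the leading indicator is the time from a release's first block to its later allow. This sketch assumes the exported events were already reduced to time-ordered lines of epoch seconds, a release key, and a verdict. That layout, the function name, and the sample lines are assumptions, not the event schema or real data.

```bash
#!/bin/bash
# gate_wait: reads "seconds,release,verdict" lines (assumed layout) on stdin
# and prints the seconds from each release's first block to its next allow.
gate_wait() {
  awk -F, '
    $3 == "block" && !($2 in first) { first[$2] = $1 }
    $3 == "allow" && ($2 in first) { print $2, $1 - first[$2]; delete first[$2] }'
}

# Invented sample lines: two blocks, then an allow an hour after the first block.
printf '%s\n' 1000,prod:4f2c9e1,block 1600,prod:4f2c9e1,block 4600,prod:4f2c9e1,allow |
  gate_wait   # prod:4f2c9e1 3600
```

On builds that leave no record of a managed hook's refusal, the block lines would be missing, so this measure needs a newer build or another source for them.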