What changes and where to start

Lesson 1 · 3 min

Organizations now use AI to write code at a speed that was unthinkable a year ago, yet the processes around that code haven't changed at the same pace.

The software development lifecycle (SDLC) is the process that takes software from idea to production. Most organizations run some version of the same six stages: planning, designing, building, testing, deploying, and maintaining software.

The shifts

The table below contrasts the two ends of a spectrum: the traditional SDLC and an AI-native SDLC supported by Claude. Most organizations sit somewhere between the two columns.

| Stage | Traditional SDLC | AI-native SDLC |
| --- | --- | --- |
| Plan | Requirements gathered by committee, distilled through workshops and sign-offs, written up by hand | Claude synthesizes pain points straight from the sources and captures them within intent.md, which is human readable and machine actionable |
| Design | Spec written by analysts, parsed by designers | Requirements and design compressed into one working session with an agent, guided by standards encoded as skills, versioned in Git |
| Build | Tests and code are handwritten, and documentation is written after the main development happens | Tests and code are generated by AI, and institutional knowledge is maintained as versioned machine-readable CLAUDE.md files and skills |
| Test | QA gates at stage boundaries | Continuous evals woven through implementation |
| Deploy | Humans review every line of code, and governance occurs in review cycles, often inconsistently | Layers of agentic review with human review reserved for regulated and critical code. Governance is enforced as the AI acts, with hooks as approval gates |
| Maintain | Humans watch production for bugs | Agents monitor live deployments. Any breached control band is diagnosed and written back into the loop as a new intent.md |
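
The Maintain row closes the loop back to Plan. A minimal sketch of that handoff, where a control band is a range around one metric's normal level that ends at the mean plus a number of standard deviations (σ): a reading inside the 2σ band produces no draft, and a breach of it, the tier at which Claude is invoked to diagnose, produces a draft intent.md. The names ControlBand and draft_intent, the metric, the mean and σ values, and the section layout of the draft are all hypothetical, and the diagnosis step is left as a placeholder.

```python
from dataclasses import dataclass
from typing import Optional


@dataclass(frozen=True)
class ControlBand:
    """The range around one production metric's normal level."""
    metric: str
    mean: float
    sigma: float


def draft_intent(band: ControlBand, observed: float) -> Optional[str]:
    """Return draft intent.md text on a breach, or None if the metric is in band."""
    limit = band.mean + 2 * band.sigma  # the 2σ band ends at the mean plus two σ
    if observed <= limit:
        return None  # in band: nothing to feed back into planning
    # Placeholder layout; use whatever structure your team's intent.md follows.
    return "\n".join([
        f"# Intent: bring {band.metric} back within its control band",
        "## Problem",
        f"Observed {observed}, above the 2σ band, which ends at {limit}.",
        "## Diagnosis",
        "To be completed by the monitoring agent.",
    ])


# Hypothetical metric, mean and σ, for illustration only.
errors = ControlBand("error_rate_pct", 0.5, 0.25)
print(draft_intent(errors, 2.4))
```

Writing the breach up in the same format that planning already consumes means production problems enter the cycle the same way new requirements do.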

Humans remain accountable for every decision that requires judgment.
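
One way to make that accountability enforceable is an approval gate like the one the Deploy row describes. A minimal sketch, assuming regulated and critical code can be identified by file path: every change needs agentic review, and changes that touch critical paths also need a human sign-off. The function may_merge, its parameters, and the path patterns are hypothetical, and wiring the check into an actual hook is not shown.

```python
from fnmatch import fnmatchcase

# Hypothetical patterns marking regulated or critical code.
# With fnmatch, "*" also matches "/", so nested files are covered.
CRITICAL_PATTERNS = ("payments/*", "auth/*", "migrations/*.sql")


def needs_human_review(changed_paths: list) -> bool:
    """True if any changed file matches a critical pattern."""
    return any(
        fnmatchcase(path, pattern)
        for path in changed_paths
        for pattern in CRITICAL_PATTERNS
    )


def may_merge(changed_paths: list, agent_approved: bool, human_approved: bool) -> bool:
    """Hypothetical gate: agent review always, human review for critical code."""
    if not agent_approved:
        return False
    return human_approved or not needs_human_review(changed_paths)


print(may_merge(["docs/intro.md"], agent_approved=True, human_approved=False))      # True
print(may_merge(["payments/refund.py"], agent_approved=True, human_approved=False))  # False
```

Because the rule lives in code, it applies the same way to every change instead of depending on who happens to run the review.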

How the plays work

The plays are the core of the playbook and are grouped into six non-linear stages (Plan, Design, Build, Test, Deploy, Maintain), which together cover the complete lifecycle.

Each play covers:

  • What changes
  • Getting started
  • Concrete steps for implementation
  • Governance considerations
  • How you measure whether it worked

Each play names its dependencies under "Prerequisites," which the dependency graph further illustrates.

The play dependency graph. Plays in the top row have no prerequisites. A solid arrow points from a play to the plays that build on it; a dotted arrow means the earlier play helps but is not required.
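
The two arrow types can be read as a simple rule for choosing what to adopt next. A minimal sketch, assuming solid arrows are hard prerequisites and dotted arrows only affect ordering. The names Play, ready_plays, requires, and helped_by are hypothetical, as are "Example play A", "Example play B", and their edges; they stand in for the real graph.

```python
from dataclasses import dataclass


@dataclass(frozen=True)
class Play:
    """Hypothetical model of one node in the dependency graph."""
    name: str
    requires: frozenset = frozenset()   # solid arrows: must be done first
    helped_by: frozenset = frozenset()  # dotted arrows: helpful, not required


def ready_plays(plays: list, done: set) -> list:
    """Names of plays you can start now, fewest missing helpers first."""
    ready = [p for p in plays if p.name not in done and p.requires <= done]
    ready.sort(key=lambda p: len(p.helped_by - done))
    return [p.name for p in ready]


INTENT = "Capture as intent.md"
SKILLS = "Skills as institutional knowledge"
PLAYS = [
    Play(INTENT),
    Play(SKILLS),
    # Placeholder plays with invented edges, for illustration only.
    Play("Example play A", frozenset({INTENT}), frozenset({SKILLS})),
    Play("Example play B", frozenset({"Example play A"})),
]

print(ready_plays(PLAYS, set()))     # only plays with no required prerequisites
print(ready_plays(PLAYS, {INTENT}))  # A unlocks, but ranks after SKILLS
```

In this sketch, a missing dotted-arrow play never blocks progress; it only moves the dependent play further down the list.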

Pick your first play

The plays are modular, so each organization can choose which stages to transform first, and when, based on its own needs.

The six plays in the top row of the graph above have no prerequisites:

  • Plan: Capture as intent.md
  • Build: Claude Code plan mode as the default starting point
  • Build: The CLAUDE.md
  • Build: Skills as institutional knowledge
  • Test: Give Claude a feedback loop
  • Deploy: Hooks as approval gates