Parallel sessions and subagents

Lesson 7 · 4 min

One engineer can drive several streams of work at once.

A parallel session is another full Claude Code instance, working a separate task in its own Git worktree. Each session has its own conversation and context window. Claude can message another session, for example when a change affects that session's work. A message carries only the text Claude writes, not the conversation history or files.
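
The isolation rule is easier to see in a toy model. This is a minimal sketch of the behavior described above, not Claude Code's implementation; the Session class, its send method, the message format, and the sample content are all hypothetical.

```python
from dataclasses import dataclass, field


@dataclass
class Session:
    """Hypothetical model of one session's private state."""
    name: str
    history: list[str] = field(default_factory=list)     # its own conversation
    files: dict[str, str] = field(default_factory=dict)  # its own worktree

    def send(self, other: "Session", text: str) -> None:
        # Only the written text crosses over; history and files stay here.
        other.history.append(f"[from {self.name}] {text}")


# Illustrative content only.
auth = Session(
    "feature-auth",
    history=["User: rename login() to sign_in()"],
    files={"auth.py": "def sign_in(): ..."},
)
limits = Session("fix-rate-limit")

auth.send(limits, "login() is now sign_in() in auth.py; update any callers.")
print(limits.history)  # one entry: the message text
print(limits.files)    # {}
```

Because the receiver gets nothing else, a useful message names the file and the change explicitly.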

A subagent runs inside a single session as a scoped helper with its own context window and tool limits. It suits jobs that recur across tasks, such as verifying that the app runs as expected.
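
A toy model can show both limits at once: the helper may call only the tools it was granted, and its raw output stays in its own context while the session receives a short report. The Subagent class, the stub tools, and the verify function are hypothetical, a sketch of the idea rather than how Claude Code is built.

```python
from dataclasses import dataclass, field

# Hypothetical stand-ins for real tools; each just returns a string.
TOOLS = {
    "Bash": lambda arg: f"output of {arg}",
    "Read": lambda arg: f"contents of {arg}",
    "Edit": lambda arg: f"edited {arg}",
}


@dataclass
class Subagent:
    name: str
    allowed: frozenset[str]                           # tool limits
    context: list[str] = field(default_factory=list)  # separate context

    def call(self, tool: str, arg: str) -> str:
        if tool not in self.allowed:
            raise PermissionError(f"{self.name} may not use {tool}")
        result = TOOLS[tool](arg)
        self.context.append(result)  # raw output is kept here only
        return result


def verify(agent: Subagent) -> str:
    """Do the noisy work, then return a one-line report."""
    agent.call("Bash", "make run")
    agent.call("Read", "plan.md")
    return f"{agent.name}: {len(agent.context)} steps run"


verifier = Subagent("verifier", frozenset({"Bash", "Read"}))
session_context = [verify(verifier)]  # the session keeps only the report
print(session_context)  # ['verifier: 2 steps run']
```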

Parallel sessions raise the number of tasks an engineer can have in flight, while subagents keep each session focused on its own task. The engineer's job is steering and reviewing all of them.

What changes

  • Traditional: One engineer works one task at a time and spends a significant part of the day or week on builds, tests, and reviews. Switching between tasks while waiting is possible, but the context switch is tiring enough that few people choose to.
  • AI-native: One engineer runs several Claude sessions at once, each in its own worktree on its own task. Repeated jobs become subagents with their own context and tool limits. The engineer's job shifts to orchestrating and, eventually, to building and monitoring loops.

Getting started

  • Prerequisites: The CLAUDE.md file, since every session reads it. The feedback loop (Stage 4: Test) also helps, because a session that can verify its own work needs less supervision from the engineer.
  • Infrastructure: A Git repository, since isolation comes from worktrees, and permission settings tuned so sessions are not waiting on approval prompts for commands the organization considers safe.
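
The permission tuning can be sketched as a small script that writes a shared settings file. It assumes project settings live in .claude/settings.json with allow and deny lists under a permissions key; check the rule syntax against the current Claude Code documentation. The chosen commands and the write_settings helper are illustrative assumptions.

```python
import json
import tempfile
from pathlib import Path

# Assumption: the organization considers these exact commands safe.
SETTINGS = {
    "permissions": {
        "allow": ["Bash(make run)", "Bash(make test)", "Bash(git status)"],
        "deny": ["Read(./.env)"],
    }
}


def write_settings(repo_root: Path, settings: dict) -> Path:
    """Hypothetical helper: create .claude/settings.json under repo_root."""
    path = repo_root / ".claude" / "settings.json"
    path.parent.mkdir(parents=True, exist_ok=True)
    # Mode "x" fails if the file exists, so current settings are never overwritten.
    with path.open("x") as f:
        json.dump(settings, f, indent=2)
    return path


# Demo against a throwaway directory instead of a real repository.
with tempfile.TemporaryDirectory() as tmp:
    written = json.loads(write_settings(Path(tmp), SETTINGS).read_text())

print(written["permissions"]["allow"])
```

Once the file is committed, each new worktree checks out the same rules.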

How to execute it

  1. The engineer splits the work into tasks that touch different files, using the plan from the plan mode play (Stage 3: Build) to see where the work is independent. Tasks that share files run in a single session, one after another.
  2. Each parallel task gets its own worktree, for example claude --worktree feature-auth in one terminal and claude --worktree fix-rate-limit in another. A worktree is a separate checkout on its own branch, which keeps sessions from colliding on the same files.
  3. Two or three sessions is a sensible starting point. The practical ceiling is how many streams one person can review properly, so add sessions only while review is keeping up.
  4. Turn repeated jobs into subagents, defined as Markdown files in .claude/agents/, each with a name, a description of when to use it, and the tools it may use. Examples include a code simplifier that strips needless complexity after the main agent finishes, a verifier that runs the app and checks behavior, and a researcher that explores the codebase and reports back without flooding the main context. Check the definitions into Git so the whole team shares them.
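
Steps 1 and 2 can be sketched as a grouping problem: tasks that share a file, directly or through another task, fall into one group, and each group gets one worktree. The file lists, the auth-logging task, and the helper function are hypothetical, and the sketch assumes the plan names the files each task will touch.

```python
def group_by_shared_files(tasks: dict[str, set[str]]) -> list[list[str]]:
    """Hypothetical helper: merge tasks whose file sets overlap."""
    order = list(tasks)  # plan order, kept within each group
    groups: list[tuple[list[str], set[str]]] = []
    for name, files in tasks.items():
        names, merged, rest = [name], set(files), []
        for group_names, group_files in groups:
            if group_files & files:  # shared file: same session
                names += group_names
                merged |= group_files
            else:
                rest.append((group_names, group_files))
        groups = rest + [(sorted(names, key=order.index), merged)]
    return [names for names, _ in groups]


# Illustrative plan: task name -> files it is expected to touch.
plan = {
    "feature-auth": {"auth.py", "routes.py"},
    "fix-rate-limit": {"limits.py"},
    "auth-logging": {"auth.py"},
}

groups = group_by_shared_files(plan)
for group in groups:
    # One worktree per group, named after the group's first task.
    print(f"claude --worktree {group[0]}  # {' -> '.join(group)}")
# claude --worktree fix-rate-limit  # fix-rate-limit
# claude --worktree feature-auth  # feature-auth -> auth-logging
```

The number of groups is only an upper bound on parallel sessions; review capacity (step 3) decides how many to start.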

What it looks like

.claude/agents/verifier.md:

markdown
---
name: verifier
description: Runs the app and checks the change works before the session reports done
tools: Bash, Read
---
Start the app with make run. Exercise the changed behavior and the two
nearest neighboring flows. Report what you ran, what you saw, and any
behavior that does not match plan.md. Do not fix anything; report only.
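
Since the whole team shares these definitions, a small check can confirm each one has the three fields this lesson asks for. This is a minimal sketch that handles only flat key: value front matter, not full YAML; the parse_agent helper and the rule that all three fields are mandatory are assumptions.

```python
# Assumption: team policy requires all three fields in every definition.
REQUIRED = ("name", "description", "tools")


def parse_agent(text: str) -> tuple[dict[str, str], str]:
    """Hypothetical helper: split a definition into fields and prompt body."""
    lines = [line.rstrip() for line in text.strip().splitlines()]
    if not lines or lines[0] != "---":
        raise ValueError("missing opening ---")
    end = lines.index("---", 1)  # raises ValueError if never closed
    fields = {}
    for line in lines[1:end]:
        if line:  # skip blank lines
            key, _, value = line.partition(":")
            fields[key.strip()] = value.strip()
    missing = [key for key in REQUIRED if not fields.get(key)]
    if missing:
        raise ValueError(f"missing fields: {missing}")
    return fields, "\n".join(lines[end + 1:])


# Shortened version of the verifier definition.
definition = """---
name: verifier
description: Runs the app and checks the change works
tools: Bash, Read
---
Do not fix anything; report only.
"""

fields, body = parse_agent(definition)
tools = [tool.strip() for tool in fields["tools"].split(",")]
print(fields["name"], tools)  # verifier ['Bash', 'Read']
```

The verifier has no editing tool, but shell commands run through Bash can still change files, so the "report only" instruction is still needed.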

Governance considerations

More sessions mean more output than one engineer can approve action by action, so the controls have to come from configuration in the repo. Hooks and permission settings there apply to all sessions, and what a session does is logged and attributed to the engineer who ran it.
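
One such control is a hook that inspects a shell command before it runs. This sketch assumes a PreToolUse hook receives a JSON event on stdin with tool_name and tool_input fields, and that exit code 2 blocks the call and returns stderr to Claude; confirm both against the current hooks documentation. The blocked patterns are illustrative.

```python
import io
import json
import sys
from typing import TextIO

# Assumption: commands this team never wants a session to run.
BLOCKED = ("git push --force", "rm -rf /")


def main(stream: TextIO) -> int:
    """Return the hook's exit code: 0 to continue, 2 to block."""
    event = json.load(stream)
    if event.get("tool_name") != "Bash":
        return 0  # only shell commands are checked here
    command = event.get("tool_input", {}).get("command", "")
    for pattern in BLOCKED:
        if pattern in command:
            print(f"Blocked by repo policy: {pattern}", file=sys.stderr)
            return 2
    return 0


# As an installed hook, the script would end with: sys.exit(main(sys.stdin))
# Demo with a hand-written event instead of real stdin.
sample = {"tool_name": "Bash", "tool_input": {"command": "git push --force"}}
code = main(io.StringIO(json.dumps(sample)))
print(code)  # 2
```

Substring matching is easy to bypass (git push -f would pass), so treat a hook like this as one layer alongside the permission settings.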

How to measure it

  • Leading indicator: Concurrent sessions per engineer while review quality holds, counted from the OpenTelemetry export, and the share of the day spent steering rather than waiting.
  • Lagging indicator: Changes merged per engineer per week, read alongside the rework rate from the PR history.
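
Both indicators reduce to simple arithmetic once the data is exported. This sketch assumes session start and end times have already been derived from the OpenTelemetry export, and that each merged PR is flagged if it later needed rework. The helpers, that definition of rework, and all numbers are made up for illustration.

```python
def peak_concurrent(sessions: list[tuple[int, int]]) -> int:
    """Hypothetical helper: most sessions open at once (sweep over start/end events)."""
    events = [(start, 1) for start, _ in sessions] + [(end, -1) for _, end in sessions]
    peak = current = 0
    # On ties, -1 sorts first, so back-to-back sessions do not count as overlapping.
    for _, delta in sorted(events):
        current += delta
        peak = max(peak, current)
    return peak


def merge_metrics(reworked: list[bool], weeks: int) -> tuple[float, float]:
    """Hypothetical helper: (merges per week, rework rate) for one engineer."""
    rate = sum(reworked) / len(reworked) if reworked else 0.0
    return len(reworked) / weeks, rate


# Made-up data: (start, end) in minutes, and one rework flag per merged PR.
sessions = [(0, 120), (30, 90), (60, 180), (120, 150)]
prs = [False, True, False, False]

print(peak_concurrent(sessions))    # 3
print(merge_metrics(prs, weeks=2))  # (2.0, 0.25)
```

If merges per week and the rework rate rise together, review is probably no longer keeping up with the number of sessions.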