Claude Code plan mode as the default starting point

Lesson 4 · 6 min

Engineers start Claude Code sessions in plan mode, give Claude the approved spec.md from Stage 2: Design, and let it interview them, iterating on the plan until they are happy with it.

What changes

  • Traditional: An engineer reads the design and starts writing code. How the change will be made, down to which files and which tests, stays in the engineer's head or at best in a ticket comment. Nobody else can review it. The first thing a reviewer sees is the finished diff, and by then rework is slow.
  • AI-native: Work starts with a written plan that Claude produces in plan mode, where it can read the codebase without changing anything. The engineer corrects the plan before code is written, and the approved version is committed as plan.md for later stages to check against.

Getting started

  • Prerequisites: The intent artifact (intent.md or spec.md), if one exists. A CLAUDE.md file also helps.
  • Infrastructure: Claude Code with access to the repository.
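
To make plan mode the default for a whole team, it can be set once in the repository's shared settings. This is a minimal sketch, assuming your Claude Code version reads .claude/settings.json and accepts "plan" for permissions.defaultMode; check both against the current settings documentation. The helper name default_to_plan_mode is hypothetical.

```python
import json
from pathlib import Path


def default_to_plan_mode(repo: Path) -> Path:
    """Hypothetical helper: make new sessions in this repo start in plan mode."""
    path = repo / ".claude" / "settings.json"
    path.parent.mkdir(parents=True, exist_ok=True)

    # Load any existing settings so unrelated keys are preserved.
    settings = json.loads(path.read_text()) if path.exists() else {}

    # Assumption: permissions.defaultMode = "plan" selects plan mode at startup.
    settings.setdefault("permissions", {})["defaultMode"] = "plan"

    path.write_text(json.dumps(settings, indent=2) + "\n")
    return path
```

Committing the resulting file means the default travels with the repository instead of depending on each engineer remembering to switch modes.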

How to execute it

  1. Start the Claude Code session in plan mode.
  2. Give Claude the intent.md and the spec.md, and ask for an implementation plan that names the files that change, the order of the work, and the tests that prove it.
  3. Interrogate the plan: ask what the change could break, which step is riskiest, and which alternatives Claude considered and rejected.
  4. Iterate until an engineer who has never seen the conversation could implement the change from the plan alone.
  5. Commit the approved plan as plan.md. The plan joins the audit trail, and the PR review play (Stage 5: Deploy) checks the eventual diff against it.
  6. Accept the plan and let Claude implement. With a solid plan, the implementation is often a single pass.
  7. When implementation departs from the plan, update plan.md in the same commit. Consider using a hook to enforce synchronization between the two.
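
One way to approach the hook in step 7 is a Git pre-commit check that rejects any staged file the plan does not name. This is a minimal sketch, assuming plan.md sits at the repository root and lists paths separated by commas or newlines under a "## Files that change" heading. The function names and the --staged flag are hypothetical.

```python
import re
import subprocess
import sys

PLAN = "plan.md"  # Assumption: the plan lives at the repository root.


def planned_files(plan_text: str) -> set:
    """Return the paths listed under the 'Files that change' heading."""
    match = re.search(
        r"^## Files that change\n(.*?)(?=^## |\Z)", plan_text, re.M | re.S
    )
    if not match:
        return set()
    entries = re.split(r"[,\n]", match.group(1))
    # Keep the first word only, dropping annotations such as "(new)".
    return {entry.split()[0] for entry in entries if entry.strip()}


def unplanned_changes(plan_text: str, staged: set) -> list:
    """Return staged files that the plan does not mention."""
    return sorted(staged - planned_files(plan_text) - {PLAN})


def git(*args: str) -> str:
    result = subprocess.run(
        ["git", *args], check=True, capture_output=True, text=True
    )
    return result.stdout


# Hypothetical flag: the pre-commit hook runs this script with --staged.
if __name__ == "__main__" and "--staged" in sys.argv:
    names = git("diff", "--cached", "--name-only", "-z").split("\0")
    # Read the staged plan, so updating plan.md in the same commit passes.
    drift = unplanned_changes(git("show", f":{PLAN}"), set(filter(None, names)))
    if drift:
        # A string argument goes to stderr with exit status 1, blocking the commit.
        sys.exit("Not listed in plan.md: " + ", ".join(drift))
```

The check catches drift only at the file level. A change of approach inside a listed file still needs a reviewer to notice it.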

What it looks like

The plan below is for a change at an insurer: a panel in the customer portal that shows the status of a claim. The panel calls the portal's backend, claims-api, which reads from claims-core, an older internal system.

plan.md:

```markdown
# Plan: claims status self-service (from intent.md and spec.md)

## Files that change

portal/src/claims/StatusPanel.tsx (new), claims-api/routes/status.py, claims-api/tests/test_status.py

## Order of work

1. Add the status endpoint behind existing auth (R1, R2, R3).
2. Panel against the endpoint, with the 60-second cache (R1, R4).
3. Wire into the portal nav.

## Risks

The claims-core API rate-limits at 50 rps; the panel must cache (spec concern 3).

## Proof

test_status.py covers the four claim states (R2) and fails on any extra field (R3); screenshot matches the approved mock.
```

R1 to R4 are the numbered requirements in spec.md, and concern 3 is a risk that spec.md flagged. Because the plan cites them, a reviewer can check the plan against the spec line by line.
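
Part of that check can be mechanical. This minimal sketch, assuming requirement IDs always take the form R followed by a number, reports which requirements are missing from the plan's order of work and which are missing from its proof. The function names are hypothetical, and the plan text is abridged from the example above.

```python
import re


def cited_ids(plan: str, heading: str) -> set:
    """Return the requirement IDs cited under one '## heading' of the plan."""
    pattern = rf"^## {re.escape(heading)}\n(.*?)(?=^## |\Z)"
    match = re.search(pattern, plan, re.M | re.S)
    # Assumption: IDs look like R1, R2, and so on.
    return set(re.findall(r"\bR\d+\b", match.group(1))) if match else set()


def trace(spec_ids: set, plan: str) -> dict:
    """Hypothetical helper: list the requirements each section leaves uncited."""
    return {
        "not_scheduled": sorted(spec_ids - cited_ids(plan, "Order of work")),
        "not_proven": sorted(spec_ids - cited_ids(plan, "Proof")),
    }


SPEC_IDS = {"R1", "R2", "R3", "R4"}
PLAN_TEXT = """## Order of work
1. Add the status endpoint behind existing auth (R1, R2, R3).
2. Panel against the endpoint, with the 60-second cache (R1, R4).

## Proof
test_status.py covers the four claim states (R2) and fails on any extra field (R3).
"""

print(trace(SPEC_IDS, PLAN_TEXT))
# {'not_scheduled': [], 'not_proven': ['R1', 'R4']}
```

Every requirement is scheduled, but the proof cites only R2 and R3. A reviewer could then ask whether the screenshot is meant to cover R1, and what demonstrates R4.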

Governance considerations

Design review happens before any code is generated, when changing course is still a matter of editing a document. Plan mode enforces this itself, since Claude cannot edit files until the engineer accepts the plan. The plan and its revisions are logged along with who accepted it. Routine changes are approved by the engineer, and anything the organization classes as higher risk goes to a tech lead or architect.
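
The approval rule can be written down so that it is applied the same way every time. In this minimal sketch, the path prefixes, role names, and log fields are all hypothetical, and classing risk by path is only one option; each organization would substitute its own definition.

```python
import hashlib
from datetime import datetime, timezone

# Hypothetical risk rule: changes under these paths count as higher risk.
HIGH_RISK_PREFIXES = ("claims-api/auth/", "migrations/")
SENIOR_ROLES = {"tech_lead", "architect"}  # Hypothetical role names.


def allowed_roles(files: list) -> set:
    """Return the roles that may accept a plan touching these files."""
    if any(path.startswith(HIGH_RISK_PREFIXES) for path in files):
        return SENIOR_ROLES
    return SENIOR_ROLES | {"engineer"}


def record_approval(plan_text: str, files: list, approver: str, role: str) -> dict:
    """Build an audit entry, or refuse if the role cannot accept this plan."""
    if role not in allowed_roles(files):
        raise PermissionError(f"{role} cannot accept this plan")
    return {
        # The hash ties the approval to one exact revision of the plan.
        "plan_sha256": hashlib.sha256(plan_text.encode()).hexdigest(),
        "approver": approver,
        "role": role,
        "accepted_at": datetime.now(timezone.utc).isoformat(),
    }
```

Because the entry stores a hash, any later edit to plan.md no longer matches the logged approval, which makes unapproved revisions visible.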

How to measure it

  • Leading indicator: Share of changes that merge from the first implementation pass, and time from plan approval to merged PR, both taken from the PR metadata.
  • Lagging indicator: Rework cycles per change, again from the PR metadata, and how often the merged diff still matches the committed plan.md.
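
The four measures above can be computed from a handful of fields per PR. This is a minimal sketch with hypothetical field names. It assumes "first pass" means zero rework cycles and that a diff "matches" the plan when it changes exactly the files the plan lists.

```python
from dataclasses import dataclass
from datetime import datetime
from statistics import median


@dataclass
class MergedPR:
    """Hypothetical record assembled from PR metadata and the committed plan."""
    plan_approved_at: datetime
    merged_at: datetime
    rework_cycles: int
    planned_files: set
    changed_files: set


def indicators(prs: list) -> dict:
    """Compute leading and lagging indicators for a non-empty list of PRs."""
    n = len(prs)
    hours = [
        (pr.merged_at - pr.plan_approved_at).total_seconds() / 3600 for pr in prs
    ]
    return {
        # Leading. Assumption: first pass means no rework cycles.
        "first_pass_share": sum(pr.rework_cycles == 0 for pr in prs) / n,
        "median_hours_to_merge": median(hours),
        # Lagging. Assumption: a match is the same file set, ignoring plan.md.
        "rework_per_change": sum(pr.rework_cycles for pr in prs) / n,
        "plan_match_share": sum(
            pr.changed_files - {"plan.md"} == pr.planned_files for pr in prs
        ) / n,
    }
```

The median is used for time to merge so that one PR left open for weeks does not dominate the figure.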

Claude Code in auto mode

Claude Code can also run in auto mode: the engineer iterates on the plan and approves it, and Claude then applies each change without a per-edit prompt. As the guardrails from the later plays mature (a tuned CLAUDE.md, skills that encode policy, hooks that block unsafe actions, and a test suite Claude can run), auto mode becomes the default for routine work, meaning changes with a tight spec.md, a small blast radius, and code the tests already cover.
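
Those three conditions can be turned into an explicit checklist. This minimal sketch uses hypothetical proxies: open questions stand in for how tight the spec is, and file count stands in for blast radius. The threshold and all names are assumptions to tune per team.

```python
MAX_FILES = 5  # Hypothetical limit for a "small" blast radius.


def auto_mode_blockers(open_questions: int, files: set, covered: set) -> list:
    """Return reasons a change is not routine; an empty list means it qualifies."""
    blockers = []
    if open_questions > 0:
        blockers.append("spec.md has open questions")
    if len(files) > MAX_FILES:
        blockers.append("blast radius is too large")
    # Assumption: covered holds the paths the existing tests already exercise.
    uncovered = sorted(files - covered)
    if uncovered:
        blockers.append("no test coverage: " + ", ".join(uncovered))
    return blockers
```

Returning reasons rather than a yes or no tells the engineer what to fix before the change can run unattended.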

The engineer's role shifts from watching the agent edit and reviewing each action to reviewing artifacts after longer autonomous sessions. Combined with worktrees, auto mode also lets individuals and teams run sessions in parallel, and it is fundamental to running the SDLC autonomously and closing the loop, as described in Stage 6: Maintain.
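
A Git worktree gives each session its own directory and branch on top of one shared repository, so parallel sessions do not overwrite each other's files. This minimal sketch creates one worktree per task; the branch prefix, the directory layout, the main base branch, and the function names are assumptions.

```python
import subprocess


def worktree_command(task: str, base: str = "main") -> list:
    """Build the Git command that creates a new branch and worktree for a task."""
    branch = f"claude/{task}"      # Hypothetical branch naming scheme.
    path = f"../worktrees/{task}"  # Hypothetical location outside the repo.
    return ["git", "worktree", "add", "-b", branch, path, base]


def create_worktrees(tasks: list, run=subprocess.run) -> None:
    """Create one worktree per task; call this from inside the repository."""
    if len(set(tasks)) != len(tasks):
        raise ValueError("task names must be unique")
    for task in tasks:
        # check=True stops at the first failure, such as an existing branch.
        run(worktree_command(task), check=True)
```

Each session then starts in its own directory with its own plan.md, and the branches meet again at PR review.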

Legacy systems and the source of truth

Existing SDLC processes likely already track artifacts, just not in Markdown files. Work items may be in Jira, requirements in a tool with regulatory traceability built in, designs in Figma, and change approvals with a change board. Those systems are hard to displace because auditors and regulators already accept them and other teams depend on them, so the AI-native SDLC has to fit around what exists. For each artifact the process produces, name one system as the source of truth and let the others hold a copy or a link.
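
That rule is easy to state as data and easy to check. In this minimal sketch, the registry format and its assignments are hypothetical examples, not a recommended mapping.

```python
# Hypothetical registry: artifact -> {system: role}.
# Assumed roles: "source" (authoritative), "copy", or "link".
REGISTRY = {
    "work item": {"jira": "source", "repo": "link"},
    "design": {"figma": "source", "repo": "link"},
    "plan": {"repo": "source", "jira": "link"},
}


def violations(registry: dict) -> list:
    """Return artifacts that do not have exactly one source of truth."""
    return sorted(
        artifact
        for artifact, systems in registry.items()
        if list(systems.values()).count("source") != 1
    )


print(violations(REGISTRY))
# []
```

The check fails in both directions: an artifact with no source has no authoritative record, and one with two sources has no tiebreaker when they disagree.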

The following configurations are options for doing this, and the choice can differ per artifact:

  • The repo as the source of truth. The Markdown artifacts are the authoritative record, and the legacy system references files within commits. This can be one of the cleanest configurations for engineering-led organizations as all records live in one tool with one timestamp authority.
  • The legacy system is the truth. Jira, ServiceNow, or the requirements tool holds the authoritative record, and the Markdown artifacts are working copies. Claude reads the record at the start of the session and writes the outcome back through a Model Context Protocol (MCP) connector in the same session that produced the spec or the plan.
  • Linkage as the minimum bar. All artifacts note the record ID, and all legacy records contain the commit SHA of the Markdown file. The linkage option is a good place to start when transitioning to the AI-native SDLC as there are two sources of truth.
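
Linkage holds only if both directions are kept current, which a small check can verify. This minimal sketch assumes the Markdown file carries a line such as "Record: ABC-123" and that the legacy record has already been fetched into a dictionary. The line format, the id and commit_sha fields, and the function name are hypothetical.

```python
import re


def link_problems(markdown: str, record: dict, latest_sha: str) -> list:
    """Return broken links between a Markdown artifact and its legacy record."""
    problems = []

    # Artifact to record. Assumption: a line of the form "Record: <ID>".
    match = re.search(r"^Record:\s*(\S+)", markdown, re.M)
    if not match:
        problems.append("artifact has no record ID")
    elif match.group(1) != record["id"]:
        problems.append("artifact points at a different record")

    # Record to artifact. Assumption: the record stores a full commit SHA.
    sha = record.get("commit_sha")
    if not sha:
        problems.append("record has no commit SHA")
    elif sha != latest_sha:
        problems.append("record points at a stale commit")

    return problems
```

The latest_sha value can come from git log -n 1 --format=%H -- plan.md, which prints the most recent commit that touched the file.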

The legacy system and the AI-native, Markdown-first system can coexist as long as the two are linked or one is declared the source of truth.