Once the product owner approves intent.md, Claude turns it into a requirements and design spec, guided by the organization's skills for brand, security, compliance, and UX.

The product owner reviews that spec but doesn't write it. The goal is a spec the engineering team can plan against, with areas of concern flagged.

Front-end work is the clearest example. Once intent.md is accepted, the product owner uses it to mock up the design in Claude Design (beta), iterates on the mock, and then exports it to Claude Code to build.

What changes

| Traditional | AI-native |
| :---- | :---- |
| Requirements and design are separate phases run by separate teams. Analysts formalize the idea into requirements, and designers then parse those back into a design. The separation exists for accountability, but it is slow and lossy. | Both phases happen in a single prompted session. Claude takes intent.md and produces a requirements and design spec, constrained by the organization's skills, with areas of concern flagged. |

Getting started

  • Prerequisites: An intent.md file, plus brand, security, compliance, and UX policies written as skills.
  • Infrastructure: A product owner with Claude access. No engineering skill is required.

How to execute it

  1. The product owner opens a session with the organization's skills available and attaches the intent.md.
  2. The product owner's prompt points at the intent, names the constraints, and demands flagged concerns. Run it by hand at first, then codify it as an organization-level slash command. Next, make the acceptance of intent.md in the intent home the trigger: a non-interactive job fires on the merge, runs the pass with the organization's skills loaded, and opens a pull request containing spec.md (the CI/CD play in Stage 5: Deploy covers the plumbing). From that point on, the product owner's first involvement is the review.
  3. The same product owner reviews the spec against the idea. Does the spec solve the stated problem, and are the open questions from intent.md answered or carried forward?
  4. Work through the flagged concerns first, since they are the points an analyst would have escalated. The product owner resolves each one with its policy owner before engineering sees the spec.
  5. Commit spec.md alongside intent.md. The file pair records what was asked for and what was decided.
  6. The product owner decides whether the spec and intent progress to build, consulting a technical lead for anything the organization classes as higher risk. A human teammate always makes this call, and accepting the spec is what starts the plan mode play in Stage 3: Build.
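The merge-triggered job in step 2 might look like the minimal sketch below. It picks out merged intents that have no spec yet and lists the commands a CI runner would execute. The folder layout (one folder per change), the branch naming, the shortened prompt, the function names, and the use of the GitHub CLI are all assumptions. The claude flags should be checked against the installed version of Claude Code.

```python
import shlex
from pathlib import PurePosixPath

# Hypothetical, shortened prompt; a real job would reuse the full one.
PROMPT = (
    "Read {intent} and produce a requirements and design spec. Apply the "
    "available skills, write it to {spec}, and describe any areas of concern."
)


def pending_specs(changed, existing):
    """Return (intent, spec) path pairs for merged intents with no spec yet."""
    pairs = []
    for path in map(PurePosixPath, changed):
        if path.name != "intent.md":
            continue
        # Step 5: spec.md sits alongside intent.md.
        spec = str(path.with_name("spec.md"))
        if spec not in existing:
            pairs.append((str(path), spec))
    return pairs


def job_commands(intent, spec, base="main"):
    """List the commands for one intent, in the order they should run."""
    # Assumption: the folder name identifies the change.
    change = PurePosixPath(intent).parent.name
    branch = f"spec/{change}"
    prompt = PROMPT.format(intent=intent, spec=spec)
    return [
        ["git", "switch", "-c", branch, base],
        # Assumption: -p runs non-interactively and acceptEdits allows the file write.
        ["claude", "-p", prompt, "--permission-mode", "acceptEdits"],
        ["git", "add", spec],
        ["git", "commit", "-m", f"Add spec for {change}"],
        ["git", "push", "-u", "origin", branch],
        # The job opens a pull request and stops; a human decides on the merge.
        ["gh", "pr", "create", "--fill"],
    ]


if __name__ == "__main__":
    # Hypothetical paths changed by a merge.
    merged = ["intents/claims-status/intent.md", "README.md"]
    for intent, spec in pending_specs(merged, existing=set()):
        for command in job_commands(intent, spec):
            print(shlex.join(command))
```

The sketch prints the commands instead of running them, so it can be dry-run safely. Skipping intents that already have a spec keeps a later edit to intent.md from overwriting a reviewed spec.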

What it looks like

The prompt:

Read the attached intent.md and produce a requirements and design spec for integrating it into our existing codebase. Apply the skills available to you so the plan conforms to our brand guidelines, security policies and UX standards. Document the spec fully as spec.md, ready to hand to the engineering team. Describe clearly any areas of concern, especially where you cannot satisfy contradicting policies.

The intent.md behind this example comes from an insurer that wants customers to see the status of a claim in its portal. In it, claims-api is the portal's backend and claims-core is the older internal system that holds the claims. The prompt above turns it into this spec.md:

```markdown
# Spec: claims status self-service
From: intent.md (J. Ortiz, claims operations). Status: ready for product owner review.
Skills applied: secure-api-review, brand-voice, portal-ux.

## Requirements
- R1. A signed-in customer sees status, next step and expected date for each open claim.
- R2. Status is one of four states: received, in review, approved, paid.
- R3. The response carries those three fields and nothing else.
- R4. What the customer sees is at most 60 seconds old.

## Design
- New endpoint GET /claims/{id}/status in claims-api, behind the gateway JWT.
- claims-api reads the claim from claims-core. The portal never calls claims-core.
- New StatusPanel on the portal claims page. It caches each answer for 60 seconds.

## How each constraint in the intent is met
| Constraint | Met by |
| :---- | :---- |
| No new PII in the portal session | R3. None of the three fields is tagged pii in the schema. |
| Existing authentication only | The gateway JWT. No new login, token or role. |

## Open questions from the intent
- Do third-party loss adjusters need access too? Not answered. Carried forward as concern 1.

## Areas of concern
1. Loss adjusters have no portal account. Giving them access breaks "existing
   authentication only", so they are left out of this spec. Owner: security.
2. The portal-ux skill says every status shows a date. The brand-voice skill says
   never to state a payment date as a commitment. I cannot satisfy both as written.
   Proposed label: "Estimated date". Owner: compliance.
3. claims-core allows 50 requests a second. The 60-second cache should keep the
   portal under that, but nobody has load tested it. Owner: claims-core team.
```

The requirements are numbered so the plan and the review can cite them. Concern 2 sets two skills against each other, the kind of clash the prompt tells Claude to flag.
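Numbered requirements can be cited from code as well. A minimal sketch, assuming the field names next_step and expected_date and the helper names to_status and StatusCache (none of which the spec fixes), shows how R2, R3, and R4 could map to an allow-list and a 60-second cache. The real StatusPanel would live in the portal's front end; Python is used here only to show the logic.

```python
import time

STATES = {"received", "in review", "approved", "paid"}  # R2
FIELDS = ("status", "next_step", "expected_date")  # R1; names are assumed
TTL_SECONDS = 60  # R4


def to_status(claim):
    """claims-api side: reduce a claims-core record to the allowed fields."""
    if claim["status"] not in STATES:
        raise ValueError(f"unknown status: {claim['status']!r}")
    # R3: copy only allow-listed fields, so new claims-core fields never leak.
    return {field: claim[field] for field in FIELDS}


class StatusCache:
    """Hypothetical panel-side cache, keyed by claim id."""

    def __init__(self, fetch, clock=time.monotonic):
        self._fetch = fetch  # stands in for GET /claims/{id}/status
        self._clock = clock  # injectable so tests need not wait
        self._entries = {}

    def get(self, claim_id):
        now = self._clock()
        entry = self._entries.get(claim_id)
        if entry is not None and now - entry[0] < TTL_SECONDS:
            return entry[1]  # still fresh, no request sent
        value = self._fetch(claim_id)
        self._entries[claim_id] = (now, value)
        return value
```

The cache also puts a rough bound on concern 3. At one request per cached claim per 60 seconds, a limit of 50 requests a second covers about 50 × 60 = 3,000 claims in view at once. That figure assumes the portal has the whole claims-core budget and that requests arrive evenly, which is why a load test is still needed.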

Governance considerations

Policy conflicts surface while the spec is written rather than in a review weeks later, because Claude reads the live policy and applies the organization's skills as constraints on the spec. The spec, the prompt that produced it, and the skill versions in force are all logged in version control. The product owner signs off on the spec and routes flagged concerns to the named policy owners.
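Routing can be partly automated when every concern names its owner. The sketch below groups concern numbers by owner and rejects any concern that has none. It assumes specs follow the example's layout (an "Areas of concern" heading, numbered items, each ending in "Owner: ..."); the function name and the shortened sample are hypothetical.

```python
import re


def route_concerns(spec_text):
    """Map each policy owner to the concern numbers assigned to them."""
    # Assumption: the section runs until the next "## " heading or end of file.
    section = re.search(
        r"^## Areas of concern\n(.*?)(?=^## |\Z)", spec_text, re.M | re.S
    )
    if section is None:
        raise ValueError("spec has no 'Areas of concern' section")

    routes = {}
    items = re.finditer(
        r"^(\d+)\. (.*?)(?=^\d+\. |\Z)", section.group(1), re.M | re.S
    )
    for item in items:
        # Collapse wrapped lines so the owner is always at the end of the string.
        text = " ".join(item.group(2).split())
        owner = re.search(r"Owner: (.+?)\.?$", text)
        if owner is None:
            raise ValueError(f"concern {item.group(1)} has no owner")
        routes.setdefault(owner.group(1), []).append(int(item.group(1)))
    return routes


# Hypothetical sample, shortened from the example spec.
SPEC = """\
## Areas of concern
1. Loss adjusters have no portal account. Owner: security.
2. The portal-ux and brand-voice skills conflict on dates.
   Proposed label: "Estimated date". Owner: compliance.
"""

if __name__ == "__main__":
    print(route_concerns(SPEC))  # {'security': [1], 'compliance': [2]}
```

Run as a pull request check, this would catch an unowned concern before review. Resolving each concern remains a conversation between the product owner and the policy owner.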

How to measure it

  • Leading indicator: Elapsed time between the intent.md commit and the spec.md commit for the same change (two Git timestamps), compared with the old requirements-plus-design cycle.
  • Lagging indicator: Requirements rework after build starts. Count spec.md commits dated after the first plan.md commit for the same change; git log gives this directly.
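Both indicators can be computed from commit timestamps. A minimal sketch, assuming the three files for a change share one folder and that lead time runs from the first intent.md commit to the first spec.md commit; the function names are hypothetical.

```python
import subprocess


def commit_times(path, repo="."):
    """Return Unix committer timestamps for commits touching path, oldest first."""
    result = subprocess.run(
        ["git", "-C", repo, "log", "--format=%ct", "--", path],
        check=True,
        capture_output=True,
        text=True,
    )
    return sorted(int(stamp) for stamp in result.stdout.split())


def lead_time_hours(intent_times, spec_times):
    """Leading indicator. Assumption: measured between the first commits."""
    if not intent_times or not spec_times:
        return None  # one of the files has not been committed yet
    return (min(spec_times) - min(intent_times)) / 3600


def rework_count(spec_times, plan_times):
    """Lagging indicator: spec.md commits after the first plan.md commit."""
    if not plan_times:
        return 0  # build has not started
    build_start = min(plan_times)
    return sum(stamp > build_start for stamp in spec_times)


def measure(folder, repo="."):
    """Assumption: intent.md, spec.md, and plan.md live in the same folder."""
    intent, spec, plan = (
        commit_times(f"{folder}/{name}", repo)
        for name in ("intent.md", "spec.md", "plan.md")
    )
    return lead_time_hours(intent, spec), rework_count(spec, plan)
```

Rebases and squash merges change committer dates, and squash merges also collapse several commits into one, so measure every change on the same branch under the same merge policy.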