Skills as institutional knowledge

Lesson 6 · 5 min

Skills are how an organization makes its institutional knowledge operational. The instructions are explicit, version-controlled, applied broadly, and updated centrally when policy changes. The rule of thumb: write a skill for institutional knowledge that must be applied consistently; don't write one for instructions that belong in CLAUDE.md or a prompt.

Getting started

  • Prerequisites: None required. Having a CLAUDE.md helps, because it keeps the agent's working knowledge in the repo, but a skill does not depend on it.
  • Infrastructure: One policy with a named owner and a written source of truth.

How to execute it

  1. Pick one piece of knowledge that is enforced inconsistently today. This could be a security standard, an API design convention, or a brand rule.
  2. Write it as a skill: a folder containing a SKILL.md whose frontmatter says when it triggers and whose body says what to do. An engineer writes it from the policy owner's source of truth, with Claude's help.
  3. Put the skill in the repo at .claude/skills/<name>/ so it ships with the code, or distribute it organization-wide through a plugin.
  4. Test that the skill triggers. Ask Claude to do the relevant task in different ways and confirm the skill loads each time.
  5. When the policy changes, change the skill and have the policy owner sign off on the change.
  6. Engineers get the new version when they pull the repo. For a plugin, release a new version and have an admin turn on auto-update, which is off by default for a marketplace you host.
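
Steps 2 and 3 describe a layout that is easy to check mechanically before testing triggers. Here is a minimal sketch, assuming the frontmatter holds only simple key: value fields and that your team wants each skill's name to match its folder. The functions read_frontmatter and lint_skills are hypothetical helpers, not part of Claude Code.

```python
from pathlib import Path


def read_frontmatter(text: str) -> dict[str, str]:
    """Parse simple key: value lines between the first two --- markers.

    Assumption: no nested YAML. Indented lines continue the previous value.
    """
    lines = text.splitlines()
    if not lines or lines[0].strip() != "---":
        return {}
    fields: dict[str, str] = {}
    key = None
    for line in lines[1:]:
        if line.strip() == "---":
            return fields
        if line[:1].isspace() and key:
            fields[key] += " " + line.strip()
        elif ":" in line:
            key, _, value = line.partition(":")
            key = key.strip()
            fields[key] = value.strip()
    return {}  # the closing --- was never found


def lint_skills(repo: Path) -> list[str]:
    """Hypothetical helper: report folders in .claude/skills/ that look incomplete."""
    problems = []
    for folder in sorted((repo / ".claude" / "skills").glob("*")):
        if not folder.is_dir():
            continue
        skill = folder / "SKILL.md"
        if not skill.is_file():
            problems.append(f"{folder.name}: missing SKILL.md")
            continue
        fields = read_frontmatter(skill.read_text(encoding="utf-8"))
        # Assumed team convention: the name field matches the folder name.
        if fields.get("name") != folder.name:
            problems.append(f"{folder.name}: name does not match folder")
        if not fields.get("description"):
            problems.append(f"{folder.name}: no description to trigger on")
    return problems
```

A clean result only shows that the files are in place. It does not replace step 4, because whether the description triggers the skill can only be confirmed by asking Claude to do the task.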

What it looks like

.claude/skills/secure-api-review/SKILL.md:

```markdown
---
name: secure-api-review
description: Apply the API security standard. Use whenever creating or
  modifying an external-facing endpoint, reviewing API code, or
  generating an OpenAPI spec.
---
# Secure API review
When you create or change an API endpoint:
1. Authentication: every endpoint requires the gateway JWT;
   no anonymous routes outside /health.
2. Input validation: validate request bodies against the OpenAPI
   schema and reject unknown fields.
3. Audit: every state-changing endpoint emits an audit event with
   actor, action, entity and timestamp.
4. Data classification: fields tagged pii in the schema must never
   appear in logs or error messages.
Run scripts/check-endpoints.sh and include its output in your summary.
```
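
To make rules 2 and 3 concrete, here is a rough sketch of the kind of code the skill asks for. The schema, its field names, and the helpers validate_body and audit_event are all hypothetical. The validator checks only required and unknown fields, where a real endpoint would likely use a full schema validator.

```python
from datetime import datetime, timezone

# Hypothetical request schema in OpenAPI object form.
STATUS_SCHEMA = {
    "required": ["claim_id", "status"],
    "properties": {"claim_id": {"type": "string"}, "status": {"type": "string"}},
}


def validate_body(body: dict, schema: dict) -> list[str]:
    """Rule 2 (partial): report missing required fields and reject unknown ones."""
    missing = [name for name in schema.get("required", []) if name not in body]
    unknown = sorted(set(body) - set(schema["properties"]))
    # Messages name the field but never echo its value, in the spirit of rule 4.
    return [f"missing field: {name}" for name in missing] + [
        f"unknown field: {name}" for name in unknown
    ]


def audit_event(actor: str, action: str, entity: str) -> dict[str, str]:
    """Rule 3: build the event a state-changing endpoint emits."""
    return {
        "actor": actor,
        "action": action,
        "entity": entity,
        "timestamp": datetime.now(timezone.utc).isoformat(),
    }
```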

Governance considerations

A skill is a control, though an advisory one. It makes Claude likely to apply the policy while the code is written, but nothing forces a session to comply with it. A policy that must always hold needs something deterministic behind the skill, such as a hook that blocks the action or a review pass that re-checks the policy on the PR.

The skill makes violations rare, and the hook makes them close to impossible. The hook catches a violation at the edit, and the same check on the pull request catches anything that reached the branch another way. Skill invocations are logged in session traces, and the policy owner reviews skill changes like code.

How to measure it

  • Leading indicator: Time from the policy owner's approval of a policy change to the merge of the updated skill, taken from the PR on the skill folder.
  • Lagging indicator: PR review findings that cite the policy. These should fall toward zero once the skill applies the policy as the code is written. If they don't, either the skill isn't triggering or its text has drifted from the official policy.
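
Both indicators reduce to simple arithmetic once the data is exported. This is a minimal sketch, assuming ISO 8601 timestamps with a numeric UTC offset and a list of review findings with hypothetical date and text fields. How you export that data depends on your PR host.

```python
from collections import Counter
from datetime import date, datetime


def lead_time_hours(approved_at: str, merged_at: str) -> float:
    """Leading indicator: hours from policy approval to the skill PR merging."""
    delta = datetime.fromisoformat(merged_at) - datetime.fromisoformat(approved_at)
    return delta.total_seconds() / 3600


def findings_per_week(findings: list[dict], policy: str) -> dict[str, int]:
    """Lagging indicator: count findings that cite the policy, per ISO week.

    Assumption: each finding has hypothetical "date" and "text" fields, and a
    finding cites the policy by naming it. Weeks with no findings are omitted.
    """
    counts: Counter[str] = Counter()
    for finding in findings:
        if policy in finding["text"]:
            year, week, _ = date.fromisoformat(finding["date"]).isocalendar()
            counts[f"{year}-W{week:02d}"] += 1
    return dict(sorted(counts.items()))
```

If PR volume changes much from week to week, dividing each count by the number of PRs that touched endpoints would give a fairer trend.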

Hooks as build-time guardrails

A skill is an advisory control, while a hook is the deterministic layer behind it. During implementation, most of Claude's actions are file edits and shell commands, so hooks tend to fire most often in the build phase.

Build-phase hooks can:

  • Block edits to protected paths such as generated classes or a frozen package
  • Run the formatter and linter after file edits so drift never accumulates
  • Keep credentials out of the diff
  • Back any skill whose policy has to hold without exception
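
Blocking protected paths and keeping credentials out of the diff both need to happen before the edit lands. The sketch below assumes a PreToolUse hook matched on Edit|Write, where exit code 2 blocks the tool call and passes stderr to Claude. The path globs, the two secret patterns, and the decide function are illustrative assumptions, not a complete secret scanner.

```python
#!/usr/bin/env python3
import json
import os
import re
import sys
from fnmatch import fnmatchcase

# Hypothetical protected locations; replace with your own.
PROTECTED = ("*/generated/*", "*/frozen/*")
# Illustrative patterns only: an AWS access key ID and a PEM private key header.
SECRETS = (
    re.compile(r"AKIA[0-9A-Z]{16}"),
    re.compile(r"-----BEGIN [A-Z ]*PRIVATE KEY-----"),
)


def decide(event: dict) -> tuple[int, str]:
    """Return (exit code, message). Exit code 2 blocks the edit."""
    tool_input = event.get("tool_input", {})
    # Collapse ".." segments so the globs see the normalized path.
    path = os.path.normpath(tool_input.get("file_path", ""))
    if any(fnmatchcase(path, pattern) for pattern in PROTECTED):
        return 2, f"{path} is protected and cannot be edited."
    # Assumption: Write sends "content" and Edit sends "new_string".
    text = tool_input.get("content", "") + tool_input.get("new_string", "")
    if any(secret.search(text) for secret in SECRETS):
        return 2, f"This edit to {path} appears to contain a credential."
    return 0, ""


# Read stdin only when launched as a hook, detected by CLAUDE_PROJECT_DIR.
if __name__ == "__main__" and "CLAUDE_PROJECT_DIR" in os.environ:
    try:
        code, message = decide(json.load(sys.stdin))
    except json.JSONDecodeError:
        code, message = 2, "Hook input was not valid JSON, so the edit was blocked."
    if message:
        print(message, file=sys.stderr)
    sys.exit(code)
```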

A hook runs on each action that matches it, so build-phase hooks should be fast and scoped to the file that changed. Heavier checks such as the full test suite belong at the commit or the PR.
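
One way to keep a hook fast is to pick commands by file type, pass them only the changed file, and cap their running time. In this minimal sketch, the use of ruff as formatter and linter, the 10-second limit, and the run_fast_checks name are all assumptions.

```python
import subprocess
from pathlib import Path

# Assumed tooling: ruff for Python files. Other file types are skipped.
FAST_CHECKS = {".py": [["ruff", "format"], ["ruff", "check"]]}
TIMEOUT_SECONDS = 10  # assumed budget per command


def run_fast_checks(file_path: str, checks: dict = FAST_CHECKS) -> list[str]:
    """Run each command on the one changed file and collect failure output."""
    failures = []
    for command in checks.get(Path(file_path).suffix, []):
        try:
            result = subprocess.run(
                [*command, file_path],
                capture_output=True,
                text=True,
                timeout=TIMEOUT_SECONDS,
            )
        except (OSError, subprocess.TimeoutExpired) as error:
            # A missing or slow tool is reported rather than treated as a pass.
            failures.append(f"{command[0]}: not checked ({error})")
            continue
        if result.returncode != 0:
            failures.append((result.stdout + result.stderr).strip())
    return failures
```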

The following hook backs rule 4 of the secure-api-review skill shown earlier on this page. The repo belongs to an insurer, and its endpoint files live in claims-api/routes/. After each edit to one of those files, the hook runs scripts/check-endpoints.sh, the script under the repo root that the skill already names. That script fails when a field tagged pii in the OpenAPI schema reaches a log call or a raised error.
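
The contents of check-endpoints.sh are not shown here, so the code below is only a guess at logic such a script could delegate to. It takes the names of the fields tagged pii as a set, and it assumes that log calls use the standard logging method names.

```python
import ast

LOG_METHODS = {"debug", "info", "warning", "error", "exception", "critical"}


def find_leaks(source: str, path: str, pii: set[str]) -> list[str]:
    """Report pii names that appear inside a log call or a raise statement."""
    leaks = set()
    for node in ast.walk(ast.parse(source)):
        is_log_call = (
            isinstance(node, ast.Call)
            and isinstance(node.func, ast.Attribute)
            and node.func.attr in LOG_METHODS
        )
        if not (is_log_call or isinstance(node, ast.Raise)):
            continue
        # Look at attributes, variables, and string keys, including in f-strings.
        for child in ast.walk(node):
            if isinstance(child, ast.Attribute):
                name = child.attr
            elif isinstance(child, ast.Name):
                name = child.id
            elif isinstance(child, ast.Constant) and isinstance(child.value, str):
                name = child.value
            else:
                continue
            if name in pii:
                leaks.add((node.lineno, name))
    return [f"{path}:{line}: {name}" for line, name in sorted(leaks)]
```

This matches on names, not data flow, so it would miss a pii value copied into a differently named variable or an entire object passed to the logger.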

The hook is registered in .claude/settings.json. The empty args list makes Claude Code run the script directly instead of through a shell:

```json
{
  "hooks": {
    "PostToolUse": [
      {
        "matcher": "Edit|Write",
        "hooks": [
          { "type": "command",
            "command": "${CLAUDE_PROJECT_DIR}/.claude/hooks/api-policy.sh",
            "args": [] }
        ]
      }
    ]
  }
}
```

The hook needs jq. If jq is missing or fails, the hook tells Claude that the edit was not checked. Save the script as .claude/hooks/api-policy.sh and make it executable with chmod +x:

```bash
#!/bin/bash
# Backs rule 4 of the secure-api-review skill with the same script the skill runs.
file=$(jq -er '.tool_input.file_path') || {
  echo "API policy hook: jq is missing or failed, so this edit was not checked." >&2
  exit 2
}
case "$file" in
  */claims-api/routes/*.py) ;;                   # an endpoint, in the repo or a worktree
  *) exit 0 ;;                                   # not an endpoint
esac
cd "${file%/claims-api/routes/*}" || exit 2      # the checkout that holds the file
if ! found=$("$CLAUDE_PROJECT_DIR"/scripts/check-endpoints.sh "${file#"$PWD"/}"); then
  echo "secure-api-review rule 4: a pii field reaches a log or an error message." >&2
  echo "$found" >&2
  exit 2
fi
```
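
Because the script is run directly, a wrong path or a forgotten chmod +x means it cannot run at all. As a small sanity check, this sketch walks the settings shape used above and lists scripts that are missing or not executable. The broken_hooks helper is hypothetical and looks only at entries that have an args list.

```python
import json
import shutil
from pathlib import Path


def broken_hooks(repo: Path) -> list[str]:
    """Hypothetical helper: list directly run hook commands that cannot execute."""
    settings_file = repo / ".claude" / "settings.json"
    settings = json.loads(settings_file.read_text(encoding="utf-8"))
    broken = []
    for groups in settings.get("hooks", {}).values():  # one list per hook event
        for group in groups:
            for hook in group.get("hooks", []):
                # Skip entries without args, whose command is a shell string.
                if hook.get("type") != "command" or "args" not in hook:
                    continue
                script = hook["command"].replace("${CLAUDE_PROJECT_DIR}", str(repo))
                # which() returns None if the file is absent or not executable.
                if shutil.which(script) is None:
                    broken.append(script)
    return broken
```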

A hook that runs after an edit cannot undo it. Instead, exit code 2 puts the script's message in front of Claude, which can then fix the line. After an edit that logs a customer's name, Claude sees this message from the script:

```text
secure-api-review rule 4: a pii field reaches a log or an error message.
claims-api/routes/status.py:10: policy_holder_name
```
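
You can exercise the hook without starting a session by feeding it the input it reads. This is a minimal sketch: the run_hook helper is hypothetical, and the event carries only tool_input.file_path, the one field api-policy.sh uses, rather than the full payload Claude Code sends.

```python
import json
import os
import subprocess


def run_hook(command: list[str], project_dir: str, file_path: str) -> tuple[int, str]:
    """Hypothetical helper: run a hook on a fake edit, return (exit code, stderr)."""
    # Assumption: a trimmed event is enough, since the script reads one field.
    event = {"tool_input": {"file_path": file_path}}
    result = subprocess.run(
        command,
        input=json.dumps(event),  # hooks receive their event as JSON on stdin
        capture_output=True,
        text=True,
        env={**os.environ, "CLAUDE_PROJECT_DIR": project_dir},
    )
    return result.returncode, result.stderr
```

Pointed at api-policy.sh with absolute paths, a file outside claims-api/routes/ should return exit code 0, and an endpoint that logs a pii field should return 2 with the rule 4 message.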

An Edit|Write hook does not fire when a shell command rewrites the file. For that reason, the same script also runs as a required check on every pull request:

```yaml
name: API policy
on: pull_request
jobs:
  check-endpoints:          # a required check in branch protection
    runs-on: ubuntu-latest
    steps:
      - uses: actions/checkout@v4
      - run: scripts/check-endpoints.sh claims-api/routes/*.py
```

A hook that asks a human for approval belongs with the gates in Stage 5: Deploy, because an approval prompt during the build puts a person back on the critical path of every session running in parallel.